---
description: Build the access_policies value — the granular, IAM-shaped way to allow or deny add-in features
---

# Configure access_policies

`access_policies` is the add-in's access-control mechanism going forward: a JSON
list of IAM-shaped allow/deny **statements** that decide which features are
available and under what conditions. `disabled_features` is a single flat list
in which a feature is on or off for everyone; `access_policies` gives you the
same off switch *plus* conditions and effects:

| Want | `disabled_features` | `access_policies` |
|---|---|---|
| Turn a feature off for everyone | ✔ `disabled_features='skills.authoring'` | ✔ a resource-less `deny` statement (same effect) |
| Turn a feature off only on certain documents | ✗ | ✔ add a `resource` (e.g. a sensitivity label) |
| Turn a feature off *except* for approved documents (allowlist) | ✗ | ✔ `"effect": "allow"` |
| Attribute the block in UI copy / telemetry | limited | ✔ per-statement `description` and source |

A `deny` statement with **no `resource`** has exactly the effect of a
`disabled_features` entry, so anything you'd put there, you can put here. The
`resource` is what adds granularity, and its `type` is the extension point:
today the resource is a document (`open_file`, `uploaded_file`) identified by
its **Microsoft Purview sensitivity label** or, for the open document, by its
**file path**; further resource types plug into the same shape without a new
config key. New deployments should start here; `disabled_features` remains
supported for the simple flat case.
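
For an admin migrating an existing flat list, the equivalence can be sketched
as a small conversion. The helper name `disabled_to_policies` is hypothetical,
and the sketch assumes the disabled slugs are already split into a list.

```python
import json


def disabled_to_policies(slugs):
    """Hypothetical helper: one resource-less deny covering every disabled slug."""
    slugs = list(slugs)  # assumption: slugs arrive already split into a list
    if not slugs:
        return []
    # `action` accepts a single slug or an array of slugs.
    action = slugs[0] if len(slugs) == 1 else slugs
    # No `resource` key, so the deny applies to everyone, on every document.
    return [{"effect": "deny", "action": action}]


print(json.dumps(disabled_to_policies(["skills.authoring"])))
# [{"effect": "deny", "action": "skills.authoring"}]
```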

Two document-conditioned controls have worked examples in step 2:

- **Whether the add-in runs at all on an open document** (the `addin.access` kill
  switch), keyed off the open document's label or its path.
- **Whether a file may be attached as an upload** (`file.upload`), keyed off the
  *attached* file's own label — Office files and PDFs.

Every other feature can also be scoped to the open document: a `deny` turns it
off while a matching document is open.

Walk the admin through the four steps below, then hand the finished JSON to
[manifest](manifest.md#access_policies) as one more key.

## 1. Get the label GUIDs

Skip this step if every rule matches on a file path (step 2) rather than a label.

Label rules match on the label's **GUID** (`mip_label_guid`), which is stable
across renames and locales. Have the admin pull their taxonomy once with the
Purview compliance PowerShell module (no app registration needed; it uses
Microsoft's first-party sign-in):

```powershell
# One-time: Install-Module ExchangeOnlineManagement
Connect-IPPSSession -UserPrincipalName admin@theirtenant.com
Get-Label | Sort-Object Priority | Format-Table Priority, DisplayName, Name, Guid, ParentId
```

Ask them to paste the table. From it, note for each label they care about:
`Guid` (what you'll match), `DisplayName`, and `ParentId` (non-empty means it's
a *sublabel* — see the parent-label rule below).

If they can't run PowerShell, GUIDs are also visible in the Purview compliance
portal URL when a label is opened for editing, or via Microsoft Graph Explorer
(`GET /security/informationProtection/sensitivityLabels`).

## 2. Choose the statements

Ask which of these shapes they need; most tenants want the first, the second, or
both. Then substitute their GUIDs or paths.

**Block the add-in on documents with a given label** (the common ask —
"Claude must not run on our top-secret files"):

```json
{
  "effect": "deny",
  "action": "addin.access",
  "resource": {
    "type": "open_file",
    "identifiers": [{ "type": "mip_label_guid", "equals": "<guid>" }],
    "description": "Highly Confidential"
  }
}
```

**Block the add-in on documents in a given location** (for files that can't
carry a label, such as those on a network share — see the path rule below):

```json
{
  "effect": "deny",
  "action": "addin.access",
  "resource": {
    "type": "open_file",
    "identifiers": [{ "type": "file_path", "startsWith": "//fileserver/restricted/" }],
    "description": "Restricted share"
  }
}
```

**Refuse uploading files that carry a given label** ("users may not attach
restricted files"):

```json
{
  "effect": "deny",
  "action": "file.upload",
  "resource": {
    "type": "uploaded_file",
    "identifiers": [{ "type": "mip_label_guid", "equals": "<guid>" }],
    "description": "Confidential - Restricted"
  }
}
```

**Turn a feature off for everyone** (the `disabled_features` equivalent — no
`resource`, so it applies everywhere; here, no user may author skills):

```json
{ "effect": "deny", "action": "skills.authoring" }
```

**Allowlist — the add-in runs only on approved labels.** The first `allow`
written for an `(action, resource type)` flips that scope to default-deny:
only files matching an `allow`'s identifiers pass, and unlabeled files no
longer pass either. A matching `deny` still wins over a matching `allow`.

```json
{
  "effect": "allow",
  "action": "addin.access",
  "resource": {
    "type": "open_file",
    "identifiers": [
      { "type": "mip_label_guid", "equals": "<general-guid>" },
      { "type": "mip_label_guid", "equals": "<public-guid>" }
    ]
  }
}
```
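
The default-deny flip is easier to explain with the decision written out. This
is a minimal model, not the add-in's code: `addin_runs` and the placeholder
GUIDs are hypothetical, and it assumes every statement is `addin.access` on
`open_file` with `mip_label_guid` `equals` identifiers only.

```python
def addin_runs(statements, label_guid):
    """Hypothetical model. label_guid is None for an unlabeled document.

    Assumption: all statements are addin.access on open_file, GUID `equals` only.
    """
    allow_seen = allow_hit = False
    for s in statements:
        guids = {i["equals"].lower() for i in s["resource"]["identifiers"]}
        hit = label_guid is not None and label_guid.lower() in guids
        if s["effect"] == "deny" and hit:
            return False  # a matching deny wins over any allow
        if s["effect"] == "allow":
            allow_seen = True  # the scope is now default-deny
            allow_hit = allow_hit or hit
    return allow_hit if allow_seen else True


ALLOWLIST = [{
    "effect": "allow",
    "action": "addin.access",
    "resource": {"type": "open_file", "identifiers": [
        {"type": "mip_label_guid", "equals": "<general-guid>"},
        {"type": "mip_label_guid", "equals": "<public-guid>"},
    ]},
}]

print(addin_runs(ALLOWLIST, "<general-guid>"))  # True: on the allowlist
print(addin_runs(ALLOWLIST, "<other-guid>"))    # False: not listed
print(addin_runs(ALLOWLIST, None))              # False: unlabeled
print(addin_runs([], None))                     # True: no allow, so no flip
```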

Combine as needed — the value is one JSON array of statements. `action` also
accepts an array to apply one statement to several actions:

```json
[
  { "effect": "deny", "action": "addin.access", "resource": { ... } },
  { "effect": "deny", "action": ["file.upload", "skills.authoring"] }
]
```

### Statement grammar (reference)

```
statement   := { effect, action, resource? }
effect      := "allow" | "deny"
action      := <slug> | [ <slug>, ... ]          # feature slugs; unknown -> skipped + reported
resource    := { type, identifiers: [identifier, ...], description? }
type        := "open_file" | "uploaded_file"    # the extension point
identifier  := { type: "mip_label_guid" | "mip_label_name" | "file_path", <one operator> }
```

| `action` slug | Gates | Takes a `resource`? |
|---|---|---|
| `addin.access` | Whether the add-in runs at all on the open document — the kill switch | `open_file` |
| `file.upload` | Whether a file may be attached to the conversation | `uploaded_file`, `open_file` |
| `skills.authoring` | Creating, editing, and uploading skills; running admin-provisioned skills is unaffected | `open_file` |
| `thumbs` | Response feedback (thumbs up / down and the follow-up prompt) | `open_file` |
| `web_search` | The built-in web search and web fetch tools and the user-facing web-search toggle; code execution is unaffected | `open_file` |
| `permission_mode.accept_all_edits` | The "Accept all edits" and "Skip all permissions" modes; users in either go back to "Ask before edits". Connector (MCP) "Always allow" choices are unaffected | `open_file` |
| `permission_mode.dangerously_always_allow` | The "Dangerously always allow" button and the "Skip all permissions" mode it switches to; users in that mode move to "Accept all edits", or "Ask before edits" if `permission_mode.accept_all_edits` is denied too | `open_file` |

Unknown slugs are skipped and reported, which keeps the value
forward-compatible. A resource-less statement works with any slug. Every slug
can scope to `open_file`; `uploaded_file` is evaluated only for `file.upload`.
A feature named in an `open_file` statement stays off until the add-in has read
the open document's label, whether or not the document matches, and it stays
off if the label can't be read.
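
A sketch of that waiting behavior, using `web_search` denied on one label.
`feature_on`, its `label_read` flag, and `<guid>` are illustrative assumptions,
and the model covers only `deny` statements with GUID `equals` identifiers.

```python
def feature_on(statements, slug, label_read, label_guid=None):
    """Hypothetical model; assumes deny statements with GUID `equals` only."""
    scoped = []
    for s in statements:
        actions = s["action"] if isinstance(s["action"], list) else [s["action"]]
        if slug in actions and s.get("resource", {}).get("type") == "open_file":
            scoped.append(s)
    if scoped and not label_read:
        return False  # label not read yet, or unreadable: the feature stays off
    guid = (label_guid or "").lower()
    return not any(
        i["equals"].lower() == guid
        for s in scoped
        for i in s["resource"]["identifiers"]
    )


POLICY = [{
    "effect": "deny",
    "action": "web_search",
    "resource": {"type": "open_file",
                 "identifiers": [{"type": "mip_label_guid", "equals": "<guid>"}]},
}]

print(feature_on(POLICY, "web_search", label_read=False))     # False: still waiting
print(feature_on(POLICY, "thumbs", label_read=False))         # True: not named
print(feature_on(POLICY, "web_search", True, "<guid>"))       # False: matches
print(feature_on(POLICY, "web_search", True, "<other-guid>")) # True
```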

| Operator | Value | Semantics |
|---|---|---|
| `equals` | string | GUID: case-insensitive. Name: exact, case-sensitive. Path: see the path rule |
| `startsWith` | string | prefix match — `mip_label_name` (see the parent-label rule) and `file_path` |
| `endsWith` | string | suffix match — `mip_label_name` only |
| `exists` | boolean | presence check — `false` = unlabeled, `true` = any label |

Exactly one operator per identifier; `mip_label_guid` supports only `equals` and
`exists`, `file_path` only `equals` and `startsWith`. A resource needs at least
one identifier: an empty `identifiers` array never matches. Statements OR
together, and so do the identifiers within a resource. A matching `deny` beats a
matching `allow`, and the first `allow` for an `(action, resource type)` flips
that scope to default-deny. `description` is inert prose (surfaced in UI copy /
telemetry, never matched).
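
The operator table for label identifiers can be read as the short matcher
below. It is a model of the stated semantics under assumed names
(`label_matches`, `resource_matches`), not the add-in's implementation; it
leaves out `file_path` and assumes `None` stands for a missing GUID or name.

```python
def label_matches(ident, guid, name):
    """Hypothetical matcher; None stands for a missing GUID or name."""
    if "exists" in ident:
        # false = unlabeled, true = any label
        return (guid is not None) == ident["exists"]
    if ident["type"] == "mip_label_guid":
        # GUIDs compare case-insensitively
        return guid is not None and guid.lower() == ident["equals"].lower()
    if name is None:
        return False
    # mip_label_name: case-sensitive comparisons
    if "equals" in ident:
        return name == ident["equals"]
    if "startsWith" in ident:
        return name.startswith(ident["startsWith"])
    return name.endswith(ident["endsWith"])


def resource_matches(resource, guid, name):
    # Identifiers OR together; any() over an empty list is False.
    return any(label_matches(i, guid, name) for i in resource["identifiers"])


by_name = {"type": "mip_label_name", "equals": "Highly Confidential"}
print(label_matches(by_name, "<guid>", "highly confidential"))  # False: case differs
print(resource_matches({"identifiers": []}, "<guid>", None))    # False
```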

## 3. Rules to explain before they ship it

Tell the admin these six things before they ship; each is a common surprise.

**A statement does exactly what it says; nothing is implied.** Blocking the
add-in on a label (`addin.access` on `open_file`) does *not* also stop that
document from being uploaded while a *different* document is open, and vice
versa. A label blocked "in all its forms" is **two statements**: one on
`open_file`, one on `uploaded_file`. Statements, and the identifiers within
each, OR together.
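
One way to avoid forgetting the second statement is to generate the pair
together. `block_label_everywhere` is a hypothetical helper, and `<guid>` is the
usual placeholder for the admin's label GUID.

```python
import json


def block_label_everywhere(guid, description):
    """Hypothetical helper: the two denies that block a label in both forms."""
    def deny(action, resource_type):
        return {
            "effect": "deny",
            "action": action,
            "resource": {
                "type": resource_type,
                "identifiers": [{"type": "mip_label_guid", "equals": guid}],
                "description": description,
            },
        }

    return [
        deny("addin.access", "open_file"),     # add-in won't run on the document
        deny("file.upload", "uploaded_file"),  # the file can't be attached
    ]


print(json.dumps(block_label_everywhere("<guid>", "Highly Confidential"), indent=2))
```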

**Parent labels have no GUID inside a file; only sublabels do.** A document
carries its sublabel's GUID (the row with a `ParentId`). To block a whole
parent group ("everything under *Confidential*"), list each sublabel's GUID. To
also catch sublabels added later, add a match on the composed display name,
which Office writes as `"Parent - Sublabel"`; this works only on files that
carry the label's name. Include the ` - ` separator in the prefix so a sibling
label like *Confidentiality Waiver* doesn't also match:

```json
{ "type": "mip_label_name", "startsWith": "Confidential - " }
```
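
A sketch of building the whole parent-group `identifiers` array from the step 1
table. The rows and `parent_group_identifiers` are made up for illustration, and
it assumes a sublabel's `ParentId` holds its parent's `Guid`.

```python
# Hypothetical rows shaped like the Get-Label table from step 1.
LABELS = [
    {"Guid": "<conf-guid>", "DisplayName": "Confidential", "ParentId": ""},
    {"Guid": "<restricted-guid>", "DisplayName": "Restricted", "ParentId": "<conf-guid>"},
    {"Guid": "<waiver-guid>", "DisplayName": "Confidentiality Waiver", "ParentId": ""},
]


def parent_group_identifiers(rows, parent_name):
    """Hypothetical helper: every sublabel GUID plus a name prefix."""
    parent = next(r for r in rows
                  if r["DisplayName"] == parent_name and not r["ParentId"])
    # Assumption: ParentId holds the parent label's Guid.
    ids = [{"type": "mip_label_guid", "equals": r["Guid"]}
           for r in rows if r["ParentId"] == parent["Guid"]]
    # The " - " separator keeps "Confidentiality Waiver" from matching.
    ids.append({"type": "mip_label_name", "startsWith": parent_name + " - "})
    return ids


print(parent_group_identifiers(LABELS, "Confidential"))
```

The parent's own GUID is left out because no file carries it.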

**Name matching is exact and rename-hazardous.** `mip_label_name` compares the
label's display name character-for-character — case-sensitive, whitespace
included — as the labeling client wrote it, in that user's locale. `equals`,
`startsWith`, and `endsWith` are available. Prefer GUIDs; use names only for the
parent-group case above, and tell the admin a rename breaks the match.

A rule that compares names also can't match a label stored only in
`docMetadata/LabelInfo.xml`, which holds the label's GUID but not its name.
Office can store labels there rather than in the document's custom properties
once the tenant turns on co-authoring for files with sensitivity labels. A `deny`
by name alone then lets the file through, and an `allow` by name alone doesn't
admit it. Pair every name rule with the label's `mip_label_guid` in the same
resource (for a parent group, each sublabel's GUID); the build script warns on a
statement that has a name rule and no GUID rule.
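
A minimal illustration of the gap, assuming a label stored only in
`LabelInfo.xml` shows up as a GUID with no name. `denied` and `<sub-guid>` are
hypothetical.

```python
def denied(identifiers, guid, name):
    """Hypothetical model of one deny's identifiers, ORed together."""
    for i in identifiers:
        if i["type"] == "mip_label_guid" and guid.lower() == i["equals"].lower():
            return True
        if (i["type"] == "mip_label_name" and name is not None
                and name.startswith(i["startsWith"])):
            return True
    return False


NAME_ONLY = [{"type": "mip_label_name", "startsWith": "Confidential - "}]
PAIRED = NAME_ONLY + [{"type": "mip_label_guid", "equals": "<sub-guid>"}]

# Assumption: name=None models a label stored only in LabelInfo.xml.
print(denied(NAME_ONLY, "<sub-guid>", None))  # False: the file gets through
print(denied(PAIRED, "<sub-guid>", None))     # True: the GUID catches it
```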

**A label the add-in can't read fails closed.** When any statement targets
`uploaded_file`, an attachment whose label is unreadable — a Purview-*encrypted*
package, or legacy `.xls` / `.ppt` / `.doc` — is refused rather than let
through. If their sensitive labels apply encryption, that's the behavior they
want; if they must upload legacy formats, they'll need to convert them.

**"Only classified documents."** To make the add-in refuse *unlabeled* files,
write a `deny` that matches on presence rather than a GUID:

```json
{ "type": "mip_label_guid", "exists": false }
```

On `uploaded_file` this also matches formats that can't carry a label at all
(images, CSV, plain text). Tell the admin, so they aren't surprised when a
screenshot is refused.
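
The fail-closed rule and the presence rule treat "unreadable" and "unlabeled" as
different states. A sketch under assumed names (`upload_refused`, `UNREADABLE`),
covering only `deny` statements with `mip_label_guid` identifiers:

```python
UNREADABLE = object()  # hypothetical marker: encrypted package, legacy .xls/.ppt/.doc


def upload_refused(statements, label):
    """Hypothetical model; label is a GUID, None (unlabeled), or UNREADABLE.

    Assumption: deny statements with mip_label_guid identifiers only.
    """
    scoped = [s for s in statements
              if s.get("resource", {}).get("type") == "uploaded_file"]
    if not scoped:
        return False
    if label is UNREADABLE:
        return True  # fail closed once any statement targets uploaded_file
    for s in scoped:
        for i in s["resource"]["identifiers"]:
            if "exists" in i:
                hit = (label is not None) == i["exists"]
            else:
                hit = label is not None and label.lower() == i["equals"].lower()
            if hit:
                return True
    return False


ONLY_CLASSIFIED = [{
    "effect": "deny",
    "action": "file.upload",
    "resource": {"type": "uploaded_file",
                 "identifiers": [{"type": "mip_label_guid", "exists": False}]},
}]

print(upload_refused(ONLY_CLASSIFIED, None))        # True: e.g. a screenshot
print(upload_refused(ONLY_CLASSIFIED, UNREADABLE))  # True: fails closed
print(upload_refused(ONLY_CLASSIFIED, "<guid>"))    # False: labeled
```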

**A path rule matches the path exactly as Office reports it.** `file_path`
compares against the open document's path or URL as the Office host spells it,
with three normalizations only: ASCII letters are case-folded, `\` and `/` are
the same separator in Windows paths (`"//fileserver/restricted/"` and
`"\\\\fileserver\\restricted\\"` are the same prefix — the forward-slash form
avoids JSON escaping), and a `file:` URL is read as the path it names. Beyond
that:

- End every prefix with a separator — `//fileserver/restricted` also matches
  `//fileserver/restricted-archive/`.
- Nothing resolves aliases. The same share reached through a mapped drive letter,
  a DFS namespace, or another server name is a different path — add each
  spelling as another identifier.
- SharePoint and OneDrive documents report a percent-encoded URL (`%20` for a
  space); write the prefix encoded the same way. Non-ASCII characters must match
  exactly.
- A document with no path — unsaved, or one Office can't report a path for —
  never matches a `deny`, and is refused under an `allow` list, like an
  unlabeled document.
- Only the open document is gated. Uploads have no path, so `file_path` never
  matches `uploaded_file`. A document saved to a new location is judged by the
  new path once the pane regains focus.
- Add-in versions released before `file_path` drop any statement that contains
  it, so the path rule does not apply on those versions. Keep `file_path`
  identifiers in their own statements so an older version still applies the
  label rules.
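
The case-folding and separator normalizations can be modeled as below to
sanity-check a Windows path prefix before it ships. `normalize` and
`path_matches` are hypothetical, and they do not handle `file:` URLs.

```python
import string

# Folds A-Z only; non-ASCII characters are left as they are.
ASCII_FOLD = str.maketrans(string.ascii_uppercase, string.ascii_lowercase)


def normalize(path):
    """Hypothetical model of case folding and separators, for Windows paths."""
    return path.replace("\\", "/").translate(ASCII_FOLD)


def path_matches(ident, path):
    if path is None:
        return False  # a document with no path never matches
    if "equals" in ident:
        return normalize(path) == normalize(ident["equals"])
    return normalize(path).startswith(normalize(ident["startsWith"]))


RULE = {"type": "file_path", "startsWith": "//fileserver/restricted/"}
print(path_matches(RULE, r"\\FileServer\Restricted\plan.docx"))       # True
print(path_matches(RULE, "//fileserver/restricted-archive/a.docx"))   # False
print(path_matches(RULE, r"R:\plan.docx"))  # False: a mapped drive is not resolved
```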

## 4. Validate and hand off

Read the finished array back to the admin as a table (effect / action /
resource / identifiers) before generating anything. Then pass it to
[manifest](manifest.md#access_policies) as the `access_policies` key. The build
script rejects a value that isn't valid JSON and warns on each statement that
doesn't fit the grammar above (bad `effect`, unknown resource / identifier type,
missing or duplicate operator, a `file_path` on `uploaded_file`), or that has a
name rule and no GUID rule beside it. Fix every warning now. The add-in reports
unknown action slugs and an unparseable value, but it silently drops a statement
that fails the grammar. This build-time check is the only thing that catches
it; without it the admin would ship a rule that quietly never applies.
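
For a quick pre-check while drafting, the listed warnings can be approximated as
below. This is a sketch, not the build script: `check` and its messages are made
up.

```python
import json

OPERATORS = {
    "mip_label_guid": {"equals", "exists"},
    "mip_label_name": {"equals", "startsWith", "endsWith", "exists"},
    "file_path": {"equals", "startsWith"},
}


def check(value):
    """Hypothetical pre-check; json.loads raises on a value that isn't JSON."""
    warnings = []
    for n, s in enumerate(json.loads(value)):
        if s.get("effect") not in ("allow", "deny"):
            warnings.append((n, "bad effect"))
        resource = s.get("resource")
        if resource is None:
            continue  # resource-less statements have no identifiers to check
        rtype = resource.get("type")
        if rtype not in ("open_file", "uploaded_file"):
            warnings.append((n, "unknown resource type"))
        seen = set()
        for ident in resource.get("identifiers", []):
            itype = ident.get("type")
            if itype not in OPERATORS:
                warnings.append((n, "unknown identifier type"))
                continue
            seen.add(itype)
            ops = set(ident) - {"type"}
            if len(ops) != 1 or not ops <= OPERATORS[itype]:
                warnings.append((n, "needs exactly one supported operator"))
            if itype == "file_path" and rtype == "uploaded_file":
                warnings.append((n, "file_path on uploaded_file"))
        if "mip_label_name" in seen and "mip_label_guid" not in seen:
            warnings.append((n, "name rule without a GUID rule"))
    return warnings


print(check('[{"effect": "block", "action": "thumbs"}]'))  # [(0, 'bad effect')]
```

A clean result here does not replace the build script's own check.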

`access_policies` belongs in the manifest or bootstrap. It is not one of the
eight keys Anthropic's Entra app carries as extension attrs, and a value with
more than one statement soon outgrows an attr's 256-char cap anyway (see
[update-user-attrs](update-user-attrs.md)). If they use per-user
[bootstrap](bootstrap.md), the same array goes there as a native JSON value
rather than a string.
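
A small sketch of the two forms and of how quickly the cap is reached. The
all-zero GUID is a 36-character stand-in, and placing `access_policies` at the
top level of the bootstrap object is an assumption; check
[bootstrap](bootstrap.md) for the actual shape.

```python
import json

GUID = "00000000-0000-0000-0000-000000000000"  # stand-in with a real GUID's length


def deny(action, resource_type):
    """Hypothetical helper: a deny on one label GUID."""
    return {"effect": "deny", "action": action, "resource": {
        "type": resource_type,
        "identifiers": [{"type": "mip_label_guid", "equals": GUID}]}}


policies = [deny("addin.access", "open_file"), deny("file.upload", "uploaded_file")]

# Manifest: the array serialized into a string, without extra whitespace.
manifest_value = json.dumps(policies, separators=(",", ":"))

# Bootstrap: the same array as a native value (top-level key is an assumption).
bootstrap = {"access_policies": policies}

print(len(manifest_value) > 256)  # True: two statements already exceed the cap
```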
