---
description: Build the bootstrap endpoint — per-user MCP servers, skills, dynamic config
---

# Bootstrap endpoint

You host an HTTPS GET handler. The add-in calls it at startup with the user's
Entra token, you return per-user JSON, and that response overrides the manifest
and extension attrs for that user. This is how you push structured config
(`mcp_servers`, `skills`) that flat string attrs can't carry.

## Ask first

Figure out which mode you're in before walking the spec:

- **Just want to understand it?** Answer from the sections below. Common
  questions: what's the response shape, how does `{{...}}` work, why is CORS
  biting me.
- **Building one?** Ask: new handler or editing an existing one? Lambda,
  Cloud Function, Express, Python, something else? Then jump to
  [Scaffolding](#scaffolding-a-handler) — the sections in between are the
  contract you're coding against.

## This vs extension attrs

Both deliver per-user config. Pick by what you're carrying.

| | [Extension attrs](update-user-attrs.md) | Bootstrap endpoint |
|---|---|---|
| You write | `az rest PATCH` per user | An HTTPS service |
| Carries | On Anthropic's app, only the eight keys listed there; flat strings, ≤256 chars | Any JSON — arrays, nested, base64 |
| Good for | Token rotation, region override | `mcp_servers`, `skills`, anything structured |
| Refresh | Token cache, ~1hr lag | `bootstrap_expires_at`, you control it |
| Auth | Entra token claims (passive) | You validate the JWT (active) |

If you only need to swap `gateway_token` per user, attrs are less work. The
moment you want a Linear MCP server for one team and a Jira one for another,
you need the bootstrap endpoint.

## Template interpolation

`{{key}}` templates expand in one place only: the `url` and `headers` values
of an `mcp_servers` entry. The add-in substitutes against the **merged config
chain** — manifest params, then extension attrs, then this response, each layer
overriding the one before it. You don't need to echo a value back just so a
template can see it; if `gateway_token` is already in the manifest, in an attr,
or elsewhere in this response, `{{gateway_token}}` resolves.

Every other value, `bootstrap_url` included, is used exactly as written, so a
`{{...}}` there stays literal. Tell users apart by the Entra token your endpoint
validates, not by a templated URL.

A `{{key}}` with no value (a typo, or a key never set anywhere) makes the add-in
skip that connector without showing an error, so if a connector is missing,
check its templates first.
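
Because the skip is silent, it can help to replay these rules offline before
you ship a response. This is a minimal sketch, not the add-in's own code: the
function names are hypothetical, and "no value" means the key is absent from
all three layers.

```python
import re

TEMPLATE = re.compile(r"\{\{([^{}]+)\}\}")


def merge_config(manifest: dict, attrs: dict, response: dict) -> dict:
    """Later layers win: manifest, then extension attrs, then the response."""
    return {**manifest, **attrs, **response}


def expand(text: str, config: dict) -> str:
    """Replace each {{key}}; raises KeyError if the key is not set anywhere."""
    return TEMPLATE.sub(lambda m: str(config[m.group(1)]), text)


def resolve_servers(config: dict) -> tuple:
    """Return (resolved entries, labels of entries that would be skipped)."""
    resolved, skipped = [], []
    for server in config.get("mcp_servers", []):
        try:
            # Only `url` and `headers` values expand; `label` is copied as-is.
            entry = {**server, "url": expand(server["url"], config)}
            if "headers" in server:
                entry["headers"] = {
                    name: expand(value, config)
                    for name, value in server["headers"].items()
                }
        except KeyError:
            skipped.append(server.get("label") or server.get("url"))
        else:
            resolved.append(entry)
    return resolved, skipped


# Hypothetical values: the attr overrides the manifest token, and the second
# entry has a typo in its key.
config = merge_config(
    {"gateway_token": "org-token"},
    {"gateway_token": "user-token"},
    {"mcp_servers": [
        {"url": "https://internal.yourcompany.com/mcp/risk", "label": "Risk Dashboard",
         "headers": {"Authorization": "Bearer {{gateway_token}}"}},
        {"url": "https://internal.yourcompany.com/mcp/ops", "label": "Ops",
         "headers": {"Authorization": "Bearer {{gateway_tokn}}"}},
    ]},
)
resolved, skipped = resolve_servers(config)
print(skipped)  # ['Ops']
```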

## CORS — every URL needs it

The add-in runs in a browser. Every fetch (`bootstrap_url`, every
`mcp_servers[].url`, every `skills[].url`, and `otlp_endpoint`) happens
browser-side from inside the Office taskpane. Without
`Access-Control-Allow-Origin: https://pivot.claude.ai` on the response, the
browser blocks it before the add-in sees a byte. The server returns 200, the
add-in gets nothing, and its logs don't tell you why. This is the most common
cause of "it's not working."

| URL | Where CORS lives |
|---|---|
| `bootstrap_url` | Your handler's response headers. The add-in always sends a custom header, so the browser issues an `OPTIONS` preflight before the GET; your handler, or the API Gateway / Cloud Functions layer in front of it, must answer it. See the recommended preflight response below. |
| `mcp_servers[].url` | The MCP server itself. Public ones (Linear, Atlassian) already allow it. Internal ones almost certainly don't until you add it. |
| `skills[].url` | **The bucket, not the URL.** Presigned URLs auth the request — they don't grant CORS. S3 needs a bucket CORS config, GCS needs `gsutil cors set`, Azure needs blob service CORS rules. |
| `otlp_endpoint` | Your OTEL collector's HTTP receiver. Most collectors default to same-origin only; set `cors.allowed_origins` on the OTLP/HTTP receiver, plus `cors.allowed_headers` for anything you send in `otlp_headers`. |

For `bootstrap_url`, the recommended preflight response is:

```
Access-Control-Allow-Origin:  https://pivot.claude.ai
Access-Control-Allow-Methods: GET
Access-Control-Allow-Headers: Authorization, X-Claude-User-Agent, *
```

Allowing `*` for request headers is safe here (security comes from the Entra
token, not header filtering) and keeps preflights working if the add-in adds
headers in future. Keep `Authorization` listed by name: under the Fetch
standard, the `*` wildcard does not cover it. Keep `Allow-Origin` pinned to
`https://pivot.claude.ai`.

The presigned-URL case bites hardest: `curl` works (it ignores CORS), the
signature is valid, the object exists, and the skill still doesn't load.
Set bucket CORS once:

```bash
# S3
cat > cors.json <<'EOF'
{ "CORSRules": [{ "AllowedOrigins": ["https://pivot.claude.ai"], "AllowedMethods": ["GET"], "AllowedHeaders": ["*"] }] }
EOF
aws s3api put-bucket-cors --bucket <name> --cors-configuration file://cors.json
```

```bash
# GCS
cat > cors.json <<'EOF'
[{"origin": ["https://pivot.claude.ai"], "method": ["GET"], "responseHeader": ["*"]}]
EOF
gsutil cors set cors.json gs://<bucket>
```

```bash
# Azure
az storage cors add --services b --methods GET --origins https://pivot.claude.ai --allowed-headers '*' --account-name <name>
```

To debug a CORS failure, open the browser devtools inside the taskpane
(right-click → Inspect on Windows, or attach via Safari's Develop menu on Mac)
and find the request in the Network tab. A CORS block shows as a failed
request with no response body and a console error naming the origin.
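
You can also approximate the browser's preflight check from a terminal. A
rough sketch for `bootstrap_url`, assuming `entra_sso=1` (so `Authorization`
is among the requested headers). The helper names are hypothetical, and it
covers only status, origin, and headers, not every rule a browser applies.

```python
import urllib.error
import urllib.request

ORIGIN = "https://pivot.claude.ai"
# Assumption: entra_sso=1, so both headers are on the real request.
REQUEST_HEADERS = ["authorization", "x-claude-user-agent"]


def preflight_problems(status: int, headers: dict) -> list:
    """List reasons this preflight response falls short; empty means it looks OK."""
    h = {name.lower(): value for name, value in headers.items()}
    problems = []
    if not 200 <= status < 300:
        problems.append(f"preflight returned {status}")
    if h.get("access-control-allow-origin") != ORIGIN:
        problems.append(f"Allow-Origin is not {ORIGIN}")
    allowed = {
        part.strip().lower()
        for part in h.get("access-control-allow-headers", "").split(",")
    }
    for name in REQUEST_HEADERS:
        # The * wildcard never covers Authorization; it must be named.
        covered = name in allowed or ("*" in allowed and name != "authorization")
        if not covered:
            problems.append(f"header not allowed: {name}")
    return problems


def probe(url: str) -> list:
    """Send a browser-style OPTIONS request to url and evaluate the answer."""
    request = urllib.request.Request(url, method="OPTIONS", headers={
        "Origin": ORIGIN,
        "Access-Control-Request-Method": "GET",
        "Access-Control-Request-Headers": ",".join(REQUEST_HEADERS),
    })
    try:
        with urllib.request.urlopen(request, timeout=10) as response:
            return preflight_problems(response.status, dict(response.headers.items()))
    except urllib.error.HTTPError as err:
        return preflight_problems(err.code, dict(err.headers.items()))
```

Call `probe("<bootstrap_url>")` from a network that can reach the endpoint. An
empty list only clears the preflight; the GET response needs `Allow-Origin` too.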

## Request

```
GET <bootstrap_url>                            # exactly as configured
Authorization: Bearer <entra_token>            # only if entra_sso=1 in manifest
X-Claude-User-Agent: claude-<app>/<version>    # always sent
```

`X-Claude-User-Agent` identifies which Office host the add-in is running in.
`<app>` is one of `word`, `excel`, or `powerpoint`; `<version>` is the add-in
build (e.g. `claude-excel/1.4.2`). Use it to return different skills or MCP
servers per Office product, or to gate the add-in to specific hosts for a user.
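
A minimal sketch of branching on that header. The function names and the
host-to-skill mapping are hypothetical; only the header format comes from the
request spec above.

```python
import re
from typing import Optional

USER_AGENT = re.compile(r"claude-(word|excel|powerpoint)/(\S+)")

# Hypothetical mapping from Office host to skill names.
SKILLS_BY_HOST = {"word": ["deal-memo"], "excel": ["compliance-check"]}


def parse_host(header: Optional[str]) -> Optional[tuple]:
    """Return (app, version), or None if the header is missing or malformed."""
    match = USER_AGENT.fullmatch((header or "").strip())
    return (match.group(1), match.group(2)) if match else None


def skills_for(header: Optional[str]) -> list:
    """Skill names for the calling host; unknown hosts get none."""
    host = parse_host(header)
    return SKILLS_BY_HOST.get(host[0], []) if host else []


print(parse_host("claude-excel/1.4.2"))  # ('excel', '1.4.2')
```

Any client can set this header, so treat it as a routing hint and keep identity
decisions on the validated token.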

Without `entra_sso=1` there's no Authorization header — the request is
anonymous from the add-in's side. That's fine if the endpoint sits behind
network isolation, mTLS, or another auth layer the add-in doesn't see.

With `entra_sso=1`, validate the JWT before trusting it:

| Claim | Check |
|---|---|
| `aud` | `c2995f31-11e7-4882-b7a7-ef9def0a0266` — the add-in's default app ID, or your own app's GUID if you set `graph_client_id` in the [manifest](manifest.md#entra-sso). Anything else means the token wasn't minted for this. |
| `iss` | `https://login.microsoftonline.com/<YOUR_TENANT_ID>/v2.0` — your tenant. Reject other tenants. |
| `exp` | Not expired. Libraries handle this; don't hand-roll it. |
| `oid` | The user's stable object ID. This is your lookup key — email (`upn`/`preferred_username`) can change, `oid` doesn't. |

If you set `entra_scope` in the [manifest](manifest.md#entra-sso), the Bearer
is an **access token**, not an ID token. Validate `aud` = your API's
Application ID URI (`api://<guid>`, not the client GUID) and check `scp`
contains the scope(s) you defined — `scp` is a space-delimited list when
`entra_scope` names more than one. `iss`, `exp`, `oid`, and signature
verification are the same.
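
One way to check `scp`, assuming `claims` came out of a signature-verified
token. The function and scope names are hypothetical.

```python
def has_scopes(claims: dict, required: set) -> bool:
    """True if every required scope appears as a whole entry in `scp`."""
    granted = set(claims.get("scp", "").split())
    return required <= granted


# Hypothetical scope names.
claims = {"scp": "config.readwrite profile"}
print(has_scopes(claims, {"config.read"}))  # False
```

Splitting matters: a substring test like `"config.read" in claims["scp"]` would
accept `config.readwrite` as a match.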

Signature verification needs Microsoft's JWKS
(`https://login.microsoftonline.com/<TENANT_ID>/discovery/v2.0/keys`). Use a
library — `jose` (Node), `PyJWT` + `cryptography` (Python), `Microsoft.IdentityModel.Tokens`
(.NET). Hand-rolled JWT verification is where security bugs live.
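
A minimal sketch of the ID-token path, assuming PyJWT 2.x with `cryptography`
installed, the add-in's default app ID as `aud`, and RS256-signed tokens. The
function names are hypothetical; swap in your tenant ID, and adjust `AUDIENCE`
if you set `graph_client_id` or `entra_scope`.

```python
from functools import lru_cache
from typing import Optional

TENANT_ID = "<YOUR_TENANT_ID>"
AUDIENCE = "c2995f31-11e7-4882-b7a7-ef9def0a0266"  # default app ID
ISSUER = f"https://login.microsoftonline.com/{TENANT_ID}/v2.0"
JWKS_URL = f"https://login.microsoftonline.com/{TENANT_ID}/discovery/v2.0/keys"


def bearer_token(authorization: Optional[str]) -> str:
    """Extract the token from an `Authorization: Bearer ...` header value."""
    scheme, _, token = (authorization or "").partition(" ")
    if scheme.lower() != "bearer" or not token.strip():
        raise ValueError("missing bearer token")
    return token.strip()


@lru_cache(maxsize=1)
def jwks_client():
    """Build one JWKS client per process instead of one per request."""
    import jwt  # PyJWT (assumed 2.x), imported on first use

    return jwt.PyJWKClient(JWKS_URL)


def verified_oid(authorization: Optional[str]) -> str:
    """Verify signature, aud, iss, and exp, then return the user's oid."""
    import jwt

    token = bearer_token(authorization)
    signing_key = jwks_client().get_signing_key_from_jwt(token)
    claims = jwt.decode(
        token,
        signing_key.key,
        algorithms=["RS256"],  # assumption; pinned so the token can't pick its own
        audience=AUDIENCE,
        issuer=ISSUER,
        options={"require": ["exp", "aud", "iss", "oid"]},
    )
    return claims["oid"]
```

Any failed check raises, so the caller can map exceptions to a `401` and never
touch unverified claims.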

## Response

`200 OK`, `Content-Type: application/json`, CORS header per
[above](#cors--every-url-needs-it).

The body is a flat object. Every field is optional — return only what differs
for this user. Unknown keys are ignored, so you can add fields the current
add-in version doesn't read yet and they'll light up when it ships.

### Provider keys

Any of the cloud config keys from the [manifest](manifest.md#keys-by-cloud)
table — `gateway_url`, `gateway_token`, `aws_role_arn`, `gcp_region`, etc.
Same names, same meanings, just per-user.

If you return `gateway_api_format: "vertex"`, also return `gcp_project_id` and
`gcp_region` (or set them at a lower layer) — they're path segments in the
Vertex `:rawPredict` URL the add-in constructs. `"bedrock"` needs no extras.
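
Since those keys can come from any layer, a check has to look at the merged
config, not just the response. A small sketch, assuming you keep a copy of the
manifest and attr values on hand; the function name and sample values are
hypothetical.

```python
def missing_provider_keys(manifest: dict, attrs: dict, response: dict) -> list:
    """Keys the Vertex format needs that no layer provides."""
    merged = {**manifest, **attrs, **response}
    if merged.get("gateway_api_format") != "vertex":
        return []  # "bedrock" needs no extras
    return [key for key in ("gcp_project_id", "gcp_region") if not merged.get(key)]


# Hypothetical: the region comes from the manifest, the project from nowhere.
print(missing_provider_keys(
    {"gcp_region": "us-east5"}, {}, {"gateway_api_format": "vertex"}
))  # ['gcp_project_id']
```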

### Telemetry

```json
"otlp_endpoint": "https://otel-collector.your-domain.com",
"otlp_headers": "Authorization=Bearer <collector-token>",
"otlp_resource_attributes": "team.name=platform,deployment.environment=prod"
```

`otlp_endpoint` is the base HTTPS URL of an OpenTelemetry collector you
operate; the add-in appends `/v1/traces` and posts OTLP/HTTP. `otlp_headers`
uses the standard `key1=value1,key2=value2` format.
`otlp_resource_attributes` uses the same format (matching the
standard `OTEL_RESOURCE_ATTRIBUTES` variable) and is merged into the
OpenTelemetry Resource on every span — use it when your collector requires
specific resource attributes for routing or attribution. The collector must
allow CORS from the add-in origin — see [above](#cors--every-url-needs-it).
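
If you build these strings per user, generate them from a dict rather than by
hand. A sketch with a hypothetical helper: it rejects delimiter characters
instead of escaping them, because how the add-in decodes escapes isn't
specified here.

```python
def kv_string(pairs: dict) -> str:
    """Join pairs as key1=value1,key2=value2."""
    for key, value in pairs.items():
        # "," and "=" are the format's delimiters, so reject them in keys and values.
        if "," in key or "=" in key or "," in value or "=" in value:
            raise ValueError(f"delimiter character in pair {key!r}")
    return ",".join(f"{key}={value}" for key, value in pairs.items())


print(kv_string({"team.name": "platform", "deployment.environment": "prod"}))
# team.name=platform,deployment.environment=prod
```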

### `inference_headers`

```json
"inference_headers": { "x-application-id": "app123" }
```

Extra HTTP headers attached to every request the add-in sends to your gateway
(`gateway_url`), typically accounting tags the gateway uses for cost
allocation. Applies only to gateway deployments; direct cloud connections
ignore it. The add-in passes the values through untouched, except that
`Authorization`, `x-api-key`, `Content-Type`, `Host`, `Content-Length`,
`User-Agent`, `Cookie`, and any `anthropic-*` / `x-amz-*` / `x-goog-*` header
are reserved and dropped.
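
To catch a reserved name before it gets dropped, you could check your own
headers against that list. A sketch with a hypothetical helper that ignores
case, since HTTP header names are case-insensitive.

```python
RESERVED_NAMES = {
    "authorization", "x-api-key", "content-type", "host",
    "content-length", "user-agent", "cookie",
}
RESERVED_PREFIXES = ("anthropic-", "x-amz-", "x-goog-")


def dropped_headers(inference_headers: dict) -> list:
    """Names that match the reserved list, ignoring case."""
    return [
        name for name in inference_headers
        if name.lower() in RESERVED_NAMES or name.lower().startswith(RESERVED_PREFIXES)
    ]


# "x-amz-cost-tag" is a hypothetical header that collides with a reserved prefix.
print(dropped_headers({"x-application-id": "app123", "x-amz-cost-tag": "risk"}))
# ['x-amz-cost-tag']
```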

### `mcp_servers`

Array of MCP servers the add-in connects to for this user.

```json
"mcp_servers": [
  { "url": "https://mcp.linear.app/sse", "label": "Linear" },
  {
    "url": "https://internal.yourcompany.com/mcp/risk",
    "label": "Risk Dashboard",
    "headers": { "Authorization": "Bearer {{gateway_token}}" }
  }
]
```

| Field | Description |
|---|---|
| `url` | MCP server endpoint. Interpolated. |
| `label` | Display name in the add-in UI. |
| `headers` | Optional. Sent on every request to that server. Values interpolated — this is how you thread a per-user token through without the endpoint ever seeing it. |

### `skills`

Array of skills loaded for this user. Each is either inlined as base64 or
fetched from a URL — set one or the other.

```json
"skills": [
  {
    "name": "deal-memo",
    "description": "Draft a deal memo from a term sheet",
    "url": "https://yourbucket.s3.amazonaws.com/skills/deal-memo.zip?X-Amz-..."
  },
  {
    "name": "compliance-check",
    "content": "IyBDb21wbGlhbmNlIGNoZWNrCgpSZXZpZXcgdGhlIGRvY3VtZW50IGZvci4uLg=="
  }
]
```

| Field | Description |
|---|---|
| `name` | Skill identifier. |
| `description` | Optional. Shown in the skill picker. |
| `content` | Base64 bytes. Either a zip (full skill bundle with `SKILL.md` + assets) or the raw `SKILL.md` text — the add-in sniffs which on decode. |
| `url` | Presigned URL (S3, GCS, Azure SAS). Bare GET, no auth headers added — bake auth into the signature. Response body sniffed the same way as `content`. |

Inline `content` is simplest for small text-only skills. Use `url` once
you're shipping zips with images or the base64 starts bloating the response.
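
A sketch of building both inline forms. The helper names are hypothetical.

```python
import base64
import io
import zipfile


def text_skill(name: str, skill_md: str) -> dict:
    """Inline a raw SKILL.md as base64."""
    encoded = base64.b64encode(skill_md.encode("utf-8")).decode("ascii")
    return {"name": name, "content": encoded}


def zip_skill(name: str, files: dict) -> dict:
    """Zip {path: bytes} in memory and inline the archive as base64."""
    if not any(path.split("/")[-1] == "SKILL.md" for path in files):
        raise ValueError("bundle needs a SKILL.md")
    buffer = io.BytesIO()
    with zipfile.ZipFile(buffer, "w", zipfile.ZIP_DEFLATED) as archive:
        for path, data in files.items():
            archive.writestr(path, data)
    return {"name": name, "content": base64.b64encode(buffer.getvalue()).decode("ascii")}


skill = text_skill("compliance-check", "# Compliance check\n\nReview the document for...")
```

Base64 adds about a third to the payload size, which is why larger bundles
belong behind `url`.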

### `disabled_features`

JSON array of feature slugs to lock for this user. Same vocabulary as the
[manifest key](manifest.md#disabled-features) — bootstrap is the per-user
layer. It replaces the manifest's list for that user rather than adding to it,
so repeat any org-wide slugs.

```json
"disabled_features": ["skills.authoring"]
```

### `available_models`

Model-picker override for this user — same semantics and entry forms as the
[manifest key](manifest.md#available_models). A JSON array of ids and/or
`{id, label}` objects; because it is an override, list every model the user
should keep.

```json
"available_models": [{ "id": "claude-opus-4-8", "label": "Opus 4.8" }, "claude-sonnet-5"]
```

### `access_policies`

Native JSON array of allow/deny statements — the per-user layer of the
[manifest key](manifest.md#access_policies); build the array with
[access-policies](access-policies.md). It replaces the manifest's array for
that user rather than adding to it, so repeat any org-wide statements. Pass it
as a real array, not a string:

```json
"access_policies": [
  { "effect": "deny", "action": "addin.access",
    "resource": { "type": "open_file",
      "identifiers": [{ "type": "mip_label_guid", "equals": "<guid>" }] } }
]
```
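
`disabled_features`, `available_models`, and `access_policies` all replace the
manifest value, so adding one entry for a user means resending the org-wide
ones too. A minimal sketch, assuming the handler keeps a copy of the org-wide
lists; the helper name and the extra slug are hypothetical, and the org-first
ordering is a choice, not a requirement.

```python
def with_org_entries(org_wide: list, per_user: list) -> list:
    """Org-wide entries first, then per-user ones, skipping exact duplicates."""
    merged = []
    for entry in [*org_wide, *per_user]:
        # Equality check rather than a set, since policy statements are dicts.
        if entry not in merged:
            merged.append(entry)
    return merged


ORG_DISABLED = ["skills.authoring"]  # assumed copy of the manifest's list
response = {
    # "example.feature" is a hypothetical slug.
    "disabled_features": with_org_entries(ORG_DISABLED, ["example.feature"]),
}
print(response["disabled_features"])  # ['skills.authoring', 'example.feature']
```

If a user needs nothing extra, omit the key and the manifest value applies.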

### `bootstrap_expires_at`

Epoch timestamp (seconds or milliseconds — auto-detected) for when this
config goes stale. The add-in re-fetches before expiry. Omit and the config
lives until the taskpane reloads.

Set this when you're vending short-lived tokens. Don't set it as a
keepalive — if nothing in the response expires, the refetch is wasted.
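
One way to derive the value: tie it to the earliest-expiring credential in the
response (tokens, presigned URLs) and leave it out when nothing expires. The
helper name and the five-minute safety margin are assumptions.

```python
def with_expiry(response: dict, expiries: list, margin_s: int = 300) -> dict:
    """Add bootstrap_expires_at from credential expiries given in epoch seconds."""
    if not expiries:
        return response  # nothing expires, so no refetch is needed
    # Assumption: a 300 s margin is enough headroom for clock skew.
    return {**response, "bootstrap_expires_at": int(min(expiries)) - margin_s}


# Hypothetical: one credential expires an hour before the other.
body = with_expiry({"gateway_token": "<token>"}, [1_800_003_600, 1_800_000_000])
print(body["bootstrap_expires_at"])  # 1799999700
```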

## Scaffolding a handler

A runnable Python/FastAPI reference with RBAC for `skills` and `mcp_servers`
lives at [`examples/python-bootstrap/`](../examples/python-bootstrap/). Point
the user there if they want something to copy.

When they want one built, write it for them. The contract above is what
you're coding against. Get these right:

**JWT validation is the security boundary.** Verify signature against
Microsoft's JWKS, check `aud` and `iss` exactly, pull `oid` for the user
lookup. A handler that skips this and trusts `preferred_username` from an
unverified token is an open endpoint with extra steps.

**CORS on every URL you return,** not just the handler; see the
[CORS section](#cors--every-url-needs-it). It's easy to ship a working handler
that returns presigned skill URLs from a bucket with no CORS config, in which
case the skills never load.

**User lookup is their business logic.** Leave a clear `// TODO: look up
config for oid` where the real work goes — DynamoDB, Postgres, a YAML file,
whatever they have. Don't guess; ask what their source of truth is.

**Return sparse.** Only the keys that differ from manifest defaults. An empty
`{}` is a valid response — means "this user gets the org-wide config."

Ask before writing: Lambda + API Gateway, Cloud Function, plain Express,
something else? And where does per-user config live — inline in the handler
(fine for a pilot), or read from a store?
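
Whatever the answer, the core tends to look the same. A framework-neutral
sketch, not the reference implementation: `handle`, `AuthError`, the inline
store, and the injected `verify` callable (which must do real JWT validation
and return the `oid`) are all hypothetical, and `Cache-Control: no-store` is
an added precaution for responses that carry tokens.

```python
import json
from typing import Callable, Optional

CORS = {"Access-Control-Allow-Origin": "https://pivot.claude.ai"}
PREFLIGHT = {
    **CORS,
    "Access-Control-Allow-Methods": "GET",
    "Access-Control-Allow-Headers": "Authorization, X-Claude-User-Agent, *",
}

# Hypothetical inline store, keyed by oid, holding only per-user differences.
USERS = {
    "<oid>": {"mcp_servers": [{"url": "https://mcp.linear.app/sse", "label": "Linear"}]},
}


class AuthError(Exception):
    """Raised by `verify` when the token is missing or fails validation."""


def lookup_config(oid: str) -> dict:
    # TODO: look up config for oid
    return USERS.get(oid, {})  # {} means "org-wide config"


def handle(method: str, headers: dict, verify: Callable[[Optional[str]], str]) -> tuple:
    """Return (status, headers, body) for the framework adapter to send."""
    if method == "OPTIONS":
        return 204, PREFLIGHT, ""  # preflights carry no token, so answer before auth
    if method != "GET":
        return 405, CORS, ""
    lowered = {name.lower(): value for name, value in headers.items()}
    try:
        oid = verify(lowered.get("authorization"))
    except AuthError:
        return 401, CORS, ""  # CORS on errors too, so the status is readable
    response_headers = {
        **CORS,
        "Content-Type": "application/json",
        "Cache-Control": "no-store",  # assumption: per-user bodies shouldn't be cached
    }
    return 200, response_headers, json.dumps(lookup_config(oid))
```

Injecting `verify` keeps the routing testable without a live tenant; the
Lambda, Cloud Function, or web-framework layer then only translates its request
object into `handle`'s arguments.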
