---
description: Azure admin consent URLs — one-time tenant approval for Entra SSO and Outlook Graph access
---

# Azure admin consent

**The SSO consent is only needed when `entra_sso=1`** in the manifest. Gateway
and Vertex setups with org-wide config don't use Entra and can skip it. The
Outlook Graph consent at the end of this page is separate and has its own
condition. If you set `graph_client_id` (your own Entra app), the URLs on this
page don't apply: you manage consent on your app directly.

One-time per tenant. A Global Admin opens the URL, clicks Accept, done. Until
they do, NAA (nested app authentication) sign-in inside the add-in fails for
every user in the tenant.
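
The conditions on this page can be condensed into one check. This is a minimal
sketch: the `consents_needed` helper, its 0/1 arguments, and its output labels
are hypothetical names for illustration, and it assumes you read the three
values from the manifest config yourself.

```bash
# Hypothetical helper: prints which consent steps apply, one per line.
# Args: entra_sso (0/1), deploying the Outlook manifest (0/1),
#       graph_client_id (empty or omitted if not set)
consents_needed() {
  local entra_sso="$1" outlook="$2" graph_client_id="${3:-}" found=0

  # Own Entra app: consent is managed on that app, so neither URL applies.
  if [ -n "$graph_client_id" ]; then
    echo "own-app"
    return 0
  fi

  # The two consents are independent; a tenant can need one, both, or neither.
  if [ "$entra_sso" = "1" ]; then echo "entra-sso"; found=1; fi
  if [ "$outlook" = "1" ]; then echo "outlook-graph"; found=1; fi
  if [ "$found" = "0" ]; then echo "none"; fi
}

consents_needed 0 1   # prints "outlook-graph" (SSO off, Outlook deployed)
```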

## The URL

Same URL for every customer: `/organizations/` resolves to the tenant of
whoever signs in. No substitution needed.

```
https://login.microsoftonline.com/organizations/adminconsent?client_id=c2995f31-11e7-4882-b7a7-ef9def0a0266&redirect_uri=https://pivot.claude.ai/auth/callback
```

Print the URL and tell them to open it in a browser where a **Global Admin** for
their tenant is signed in. They'll see a permissions screen listing what the
add-in reads (user profile, extension attributes). After they click **Accept**,
they land on a confirmation page: "Admin consent granted, you can close this tab."

## Verify

```bash
az ad sp show --id c2995f31-11e7-4882-b7a7-ef9def0a0266 --query appId -o tsv
```

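The lookup runs against whichever tenant `az` is signed in to, so sign in to
their tenant first. If the command returns the same GUID, the service principal
exists in their tenant, which is what accepting the consent prompt creates. If
it errors with "does not exist", consent didn't complete.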
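
A "does not exist" error from the wrong tenant looks the same as missing
consent, so it can help to confirm the tenant before trusting the result. A
minimal sketch, assuming you know the customer's tenant ID; the
`check_consent_sp` name, its messages, and its return codes are hypothetical.

```bash
APP_ID="c2995f31-11e7-4882-b7a7-ef9def0a0266"

# Hypothetical helper. Arg: the tenant ID the consent was meant for.
# Returns 0 if the service principal is found, 1 if the lookup fails,
# 2 if az is not signed in or is signed in to a different tenant.
check_consent_sp() {
  local expected_tenant="$1" tenant found

  tenant=$(az account show --query tenantId -o tsv) || return 2
  if [ "$tenant" != "$expected_tenant" ]; then
    echo "signed in to $tenant, expected $expected_tenant" >&2
    return 2
  fi

  # az errors stay on stderr so "does not exist" can be told apart from
  # a permissions or network failure.
  found=$(az ad sp show --id "$APP_ID" --query appId -o tsv) || found=""
  if [ "$found" = "$APP_ID" ]; then
    echo "service principal present"
  else
    echo "service principal not found"
    return 1
  fi
}
```

If the account has no Azure subscription in that tenant, sign in with
`az login --tenant <tenant-id> --allow-no-subscriptions`, then run
`check_consent_sp <tenant-id>`.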

## Outlook — Microsoft Graph consent

**Only needed when deploying the Outlook manifest.** Separate from the
`entra_sso` consent above, and required even if `entra_sso` is off.

Claude for Outlook reads mail and calendar through Microsoft Graph. The Graph
token stays in the user's Outlook client and is never sent to the gateway or to
Anthropic, so this consent is the same regardless of which cloud serves the
model. A Global Admin opens the URL, clicks Accept, done.

```
https://login.microsoftonline.com/organizations/v2.0/adminconsent?client_id=c2995f31-11e7-4882-b7a7-ef9def0a0266&scope=https://graph.microsoft.com/Mail.ReadWrite%20https://graph.microsoft.com/Calendars.Read%20https://graph.microsoft.com/People.Read%20https://graph.microsoft.com/User.Read%20offline_access&redirect_uri=https://pivot.claude.ai/auth/callback
```

Without this, every user hits a "Need admin approval" wall the first time
Claude tries to read mail.
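
Both consent URLs use the same `client_id`, so finding the service principal
doesn't show whether the mail and calendar scopes were granted. One way to check
is to read the tenant-wide delegated grants from Graph. A sketch, assuming `az`
2.37 or later is signed in to their tenant with directory read access and that
`offline_access` is recorded in the Graph grant alongside the other scopes; the
`missing_graph_scopes` name is hypothetical.

```bash
APP_ID="c2995f31-11e7-4882-b7a7-ef9def0a0266"
GRAPH_APP_ID="00000003-0000-0000-c000-000000000000"   # Microsoft Graph

# Hypothetical helper: prints each required scope that has no tenant-wide
# grant. Empty output means all five were found.
missing_graph_scopes() {
  local sp_id graph_id granted scope

  # Grants reference service principal object IDs, not app IDs.
  sp_id=$(az ad sp show --id "$APP_ID" --query id -o tsv) || return 2
  graph_id=$(az ad sp show --id "$GRAPH_APP_ID" --query id -o tsv) || return 2

  # consentType AllPrincipals is an admin grant covering every user.
  granted=$(az rest --method get \
    --url "https://graph.microsoft.com/v1.0/servicePrincipals/$sp_id/oauth2PermissionGrants" \
    --query "value[?consentType=='AllPrincipals' && resourceId=='$graph_id'].scope" \
    -o tsv) || return 2

  # Join lines and pad with spaces so only whole scope names match.
  granted=" $(printf '%s' "$granted" | tr '\n' ' ') "

  # Assumption: offline_access is listed in the same Graph grant.
  for scope in Mail.ReadWrite Calendars.Read People.Read User.Read offline_access; do
    case "$granted" in
      *" $scope "*) ;;
      *) echo "$scope" ;;
    esac
  done
}
```

If `missing_graph_scopes` prints anything, have the Global Admin open the
Outlook URL again and click Accept.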

**If their policy forbids consenting to a third-party app:** they can register
their own single-tenant Entra app with the same delegated Graph permissions
(Mail.ReadWrite, Calendars.Read, People.Read, User.Read, offline_access), grant
admin consent on it, and pass its client ID as `graph_client_id` when generating
the Outlook manifest. Same data flow; approval lives under their app instead of
Anthropic's.
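
The register, add permissions, and consent steps can be sketched with the Azure
CLI. This assumes `az` 2.37 or later is signed in to their tenant as a Global
Admin; the `create_graph_app` name is hypothetical. It covers permissions and
consent only: any redirect URIs the add-in's sign-in needs are not set here and
have to be configured on the app separately.

```bash
GRAPH_APP_ID="00000003-0000-0000-c000-000000000000"   # Microsoft Graph

# Hypothetical helper. Arg: display name for the new app.
# Prints the new client ID, the value to pass as graph_client_id.
create_graph_app() {
  local name="$1" scope scope_id app_id

  # Resolve each scope name to its ID first, so a failed lookup creates nothing.
  # The positional parameters are reused as the list of "<id>=Scope" entries.
  set --
  for scope in Mail.ReadWrite Calendars.Read People.Read User.Read offline_access; do
    scope_id=$(az ad sp show --id "$GRAPH_APP_ID" \
      --query "oauth2PermissionScopes[?value=='$scope'].id | [0]" -o tsv) || return 1
    [ -n "$scope_id" ] || { echo "unknown scope: $scope" >&2; return 1; }
    set -- "$@" "$scope_id=Scope"   # "Scope" marks a delegated permission
  done

  # AzureADMyOrg makes the app single-tenant. No redirect URIs are set here.
  app_id=$(az ad app create --display-name "$name" \
    --sign-in-audience AzureADMyOrg --query appId -o tsv) || return 1

  az ad app permission add --id "$app_id" --api "$GRAPH_APP_ID" \
    --api-permissions "$@" >&2 || return 1
  az ad sp create --id "$app_id" >/dev/null || return 1
  az ad app permission admin-consent --id "$app_id" >&2 || return 1

  echo "$app_id"
}
```

Looking up scope IDs by name avoids hard-coding five GUIDs. A newly created app
can take a moment to propagate, so if the last step fails, rerun only
`az ad app permission admin-consent --id <app-id>` rather than the whole
function.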