---
description: Diagnose deployment issues (stale config, connect failures, missing add-in)
---

# Debug a Claude Office deployment

You are helping an enterprise admin diagnose why the deployed add-in isn't
working right. Start by asking **what's wrong**, then route.

## Triage

Ask the admin to describe the symptom. Route by answer:

| Symptom | Section |
|---|---|
| Updated the manifest but users still see old config | [Stale config after update](#stale-config-after-update) |
| Add-in shows "Connection failed" | [Read the error paste](#read-the-error-paste) |
| Add-in doesn't appear in Excel/Word/PowerPoint at all | [Add-in not visible](#add-in-not-visible) |
| Want to test/iterate a manifest locally before deploying | [Sideload a manifest for local debugging](#sideload-a-manifest-for-local-debugging) |
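| Sign-in popup fails or loops | [Admin consent](#admin-consent) |
| Silent SSO fails, or an Entra (`AADSTS…`) token error appears | [Silent SSO / Entra token failures](#silent-sso--entra-token-failures) |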
| Need to see the browser console | [Opening browser devtools](#opening-browser-devtools-on-the-add-in) |

If they have an error paste from the add-in (the **Copy error details** button
on the connect-failed screen), always start there. It carries the build, the
values actually sent, the deployed manifest params, and the raw error.

---

## Read the error paste

Paste structure:

```
Claude for Office connection failed (<Provider>)
Build: <sha>

<friendly message>

Request:
  <key>: <value actually sent>
  ...

Manifest params:
  <key>: <value the deployed manifest carries>
  ...

Raw error:
<SDK/HTTP error>
```

**What to check:**

- `Request:` vs `Manifest params:` delta. Keys are the same snake_case names
  in both blocks, so diff directly. If they differ, the user typed override
  values into the form. If they match, the manifest values went through
  unchanged.
- The `m` key under `Manifest params:` is the version tag (e.g.
  `unified-1.0.0.11`). If it's lower than the version last uploaded, the user
  is on a stale manifest. Go to [Stale config](#stale-config-after-update).
- `Raw error:` is the ground truth. Common patterns:
  - `invalid_client` (401, Google) → wrong `google_client_secret` for that
    `google_client_id`. Verify in GCP Console → Credentials.
  - `Load failed (<host>)` → network blocked at the WebView layer. Firewall
    needs to allow that host.
  - `STS AssumeRoleWithWebIdentity failed` → AWS IAM OIDC provider
    misconfigured or role trust policy wrong.
  - `HTTP 401/403` (gateway) → bad token or gateway rejected the key.
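
The `Request:` vs `Manifest params:` diff can be scripted. A minimal sketch,
assuming the paste is saved to a file and its entries are space-indented
`key: value` lines as in the structure above; `paste_delta` is a hypothetical
helper, not one of the repo's scripts:

```bash
# Hypothetical helper: list Request keys that don't match Manifest params.
# Assumption: entries are space-indented "key: value" lines.
paste_delta() {
  awk '
    { sub(/\r$/, "") }                          # tolerate CRLF pastes
    /^Request:/         { block = "req"; next }
    /^Manifest params:/ { block = "man"; next }
    /^[^ ]/             { block = "";    next } # any other unindented line ends the block
    block != "" && /: / {
      line = $0
      sub(/^ +/, "", line)
      i = index(line, ": ")                     # split on the first ": " only
      key = substr(line, 1, i - 1)
      val = substr(line, i + 2)
      if (block == "req") { req[key] = val } else { man[key] = val }
    }
    END {
      for (k in req) {
        if (!(k in man))           { print k ": request only" }
        else if (req[k] != man[k]) { print k ": differs" }
      }
    }
  ' "$1" | sort
}
```

Run it as `paste_delta paste.txt`. Empty output means every value sent matches
the manifest. It prints key names only, so the output is safe to share even if
a value is sensitive.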

---

## Stale config after update

Two caches, two clocks:

| Layer | Who holds it | TTL | How to clear |
|---|---|---|---|
| Service | M365 Admin Center → Exchange Online → client | Up to **72h** for updates (24h for fresh deploys) | Wait, or redeploy with a fresh `<Id>` |
| Client | Office app's Wef folder on each machine | Until app restart, sometimes longer | Clear the cached manifests (see below) |

Microsoft's own FAQ:
> It can take up to 72 hours for add-in updates, changes from turn on or turn off to reflect for users.
>
> https://learn.microsoft.com/en-us/microsoft-365/admin/manage/centralized-deployment-faq

### Confirm what Admin Center is serving

Admin Center silently ignores re-uploads with the same `<Version>`. If you
uploaded a fix without bumping the fourth segment (e.g. `1.0.0.11` →
`1.0.0.12`), the upload never took effect. Open M365 Admin Center →
Integrated apps → your add-in → check the listed version.
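
To compare versions without eyeballing them, here is a rough sketch. It assumes
a four-segment numeric `<Version>` on its own line in the manifest; all three
function names are hypothetical:

```bash
# Hypothetical helpers. Assumption: <Version> is numeric, four segments.

# Print the <Version> value from a manifest file.
manifest_version() {
  sed -n 's:.*<Version>\([0-9.]*\)</Version>.*:\1:p' "$1" | head -n 1
}

# Print the version with its fourth segment incremented.
next_version() {
  echo "$1" | awk -F. '{ printf "%d.%d.%d.%d\n", $1, $2, $3, $4 + 1 }'
}

# Succeed when $1 is strictly older than $2 (segment-by-segment, numeric).
version_older() {
  [ "$1" != "$2" ] || return 1
  lowest=$(printf '%s\n%s\n' "$1" "$2" |
    sort -t. -k1,1n -k2,2n -k3,3n -k4,4n | head -n 1)
  [ "$lowest" = "$1" ]
}
```

For example, `version_older 1.0.0.9 "$(manifest_version manifest.xml)"` tells
you whether a listed `1.0.0.9` is behind your local file. The comparison is
numeric per segment because a plain string comparison ranks `1.0.0.9` above
`1.0.0.11`.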

### Force a client-side refresh

A stale **sideloaded** manifest is stored differently per platform:

- **macOS** — a file `<addin-id>.manifest-*.xml` in each app's
  `Documents/wef` folder, alongside every other add-in.
- **Windows** — a **registry** value under
  `HKCU:\SOFTWARE\Microsoft\Office\16.0\Wef\Developer` (there is no
  per-add-in file to delete; clearing the `Wef` *folder* is a different,
  blunter operation — see the caveat below).

Use the helper scripts. They target **only** your add-in's `<Id>` and do
direct `rm`/registry edits — they do **not** shell out to
`office-addin-dev-settings` (its removal path has burned us on customer
calls):

- macOS: [`scripts/clear-addin-cache.sh`](../scripts/clear-addin-cache.sh)
- Windows: [`scripts/clear-addin-cache.ps1`](../scripts/clear-addin-cache.ps1)

Quit Excel/Word/PowerPoint first. The scripts are **ID-first** — pass the
add-in `<Id>` directly (handy when iterating across new/multiple IDs); the
manifest path is an optional convenience that just reads `<Id>` for you.

```bash
# macOS — list everything, do nothing:
./scripts/clear-addin-cache.sh

# Dry-run by ID (preferred), or via the manifest:
./scripts/clear-addin-cache.sh --id <GUID>
./scripts/clear-addin-cache.sh ~/path/to/manifest.xml

# Actually remove (only this ID's files):
./scripts/clear-addin-cache.sh --id <GUID> --apply
```

```powershell
# Windows — same flow, registry-scoped:
.\scripts\clear-addin-cache.ps1                  # list, do nothing
.\scripts\clear-addin-cache.ps1 -Id <GUID>       # dry-run
.\scripts\clear-addin-cache.ps1 -Id <GUID> -Apply
```

Both **dry-run by default** — nothing is removed without `--apply` /
`-Apply`. No-args lists every registered add-in so you confirm the ID
first. Other add-ins are never affected.

If the ID matches nothing, the script prints **NOT cleared** and exits
non-zero. That means a typo or an already-removed add-in, *not* success. Re-run
with no arguments and copy the ID from the list. Don't escalate to a
folder-wide wipe on the strength of a miss here.
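
When clearing several IDs in one go, that exit code keeps a miss from
scrolling by unnoticed. A small macOS sketch; `clear_ids` and the
`CLEAR_SCRIPT` override are hypothetical, while `--id` / `--apply` are the
script's flags shown above:

```bash
# Hypothetical wrapper: clear each ID, report misses, fail if any ID missed.
# CLEAR_SCRIPT is an assumed override, not read by the repo's scripts.
clear_ids() {
  script=${CLEAR_SCRIPT:-./scripts/clear-addin-cache.sh}
  missed=0
  for id in "$@"; do
    # A non-zero exit is a miss (or another failure), never a success.
    if ! "$script" --id "$id" --apply; then
      echo "miss: $id" >&2
      missed=1
    fi
  done
  return "$missed"
}
```

It passes `--apply`, so dry-run each ID first, then run
`clear_ids <GUID-1> <GUID-2>`.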

**Neither script can touch the user's data.** Chat history, skills, MCP
registrations, and memory are stored by the WebView, keyed by the origin the
add-in is served from, not by add-in ID. On macOS that's a different subtree
from the manifests (`Data/Library/WebKit/WebsiteData` vs `Data/Documents/wef`);
on Windows the clear script only edits `HKCU` registry values and never deletes
files. Clearing the manifest by ID is safe on a machine whose history matters.

**You must fully restart the Office app after clearing.** Removing the
file/registry entry does nothing until the app re-reads it on launch, and
a *backgrounded* app counts as still running. Quit Excel / Word / PowerPoint,
confirm no process lingers, **then reopen**. On macOS, check with
`pgrep -f "Microsoft Excel"` and end a leftover with
`pkill -f "Microsoft Excel"` (save open files first); on Windows, check Task
Manager. The script also prints this reminder when it finishes.
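
A quick macOS check across all three apps might look like this. The
`office_running` name is hypothetical, and the Word and PowerPoint process
names are assumed to follow the same pattern as Excel's:

```bash
# Hypothetical helper: print each Office app that still has a live process.
# Assumption: process command lines contain these app names.
office_running() {
  for app in "Microsoft Excel" "Microsoft Word" "Microsoft PowerPoint"; do
    if pgrep -f "$app" >/dev/null; then
      echo "$app"
    fi
  done
}
```

No output means it's safe to reopen. It only reports; it doesn't kill
anything, so unsaved work isn't at risk.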

**Deleting local/sideloaded manifests by ID is safe and works.** In
practice, removing just the one add-in's file (macOS) or registry value
(Windows) cleanly drops that add-in and leaves the rest loading normally —
we do this routinely. Microsoft's "don't delete individual files" warning
is about a *different* cache (below), not these local dev/sideload entries;
don't let it scare you off the surgical path here.

> **Centrally-deployed (Admin Center) staleness on Windows** is a
> *different* cache: `%LOCALAPPDATA%\Microsoft\Office\16.0\Wef\<guid>\…`,
> stored under opaque hashes, **not** by add-in ID. Microsoft's official
> guidance is conservative — clear that folder's contents as a whole
> because *"deleting individual manifest files can cause all add-ins to
> stop loading."* In practice targeted deletion there can work too, but
> the filenames aren't ID-mapped so it's hard to be surgical — which is
> why these scripts deliberately do **not** touch it. If a
> centrally-deployed update is stale, prefer waiting out the service TTL or
> redeploying with a fresh `<Id>` (below) over hand-deleting that cache.
>
> ⚠️ **On Windows that wipe is destructive.** The add-in's chat history,
> skills, MCP registrations, and memory live *inside* the same tree
> (`%LOCALAPPDATA%\Microsoft\Office\16.0\Wef\webview2\…`), and Anthropic
> cannot restore them. The widely circulated "just delete the `Wef` folder"
> fix deletes the user's conversations along with the manifest cache. If
> anyone is about to do it, run
> [`:export-data`](export-data.md) first.

If it's still stale after the restart, the service-side cache hasn't caught
up. Wait, or use a fresh `<Id>` (below).

Microsoft's cache-clear doc: https://learn.microsoft.com/en-us/office/dev/add-ins/testing/clear-cache

### Nuclear option: redeploy with a fresh Id

If 72h is unacceptable, a fresh `<Id>` UUID forces Admin Center and every
client to treat it as a brand-new add-in (up to 24h for a fresh deploy, usually
much faster). Edit `manifest.xml`, replace the text inside `<Id>` with a new
UUID (`uuidgen` on macOS/Linux, `[guid]::NewGuid()` in PowerShell), and
re-upload. Because it's a separate add-in, assign users to it and remove the
old deployment so nobody ends up with both.
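
A sketch of the swap on macOS/Linux, assuming the add-in's own `<Id>` is the
first `<Id>` element in the file; `fresh_id` is a hypothetical helper:

```bash
# Hypothetical helper: print the manifest with only the first <Id> replaced.
# Assumption: the add-in's <Id> comes first and sits on a single line.
# Optional $2 supplies the new ID; otherwise uuidgen generates one.
fresh_id() {
  new_id=${2:-$(uuidgen)}
  awk -v id="$new_id" '
    !swapped && sub(/<Id>[^<]*<\/Id>/, "<Id>" id "</Id>") { swapped = 1 }
    { print }
  ' "$1"
}
```

Run `fresh_id manifest.xml > manifest.new.xml` and diff the two files before
uploading. Only the first match is replaced because a manifest can carry other
`<Id>` elements (for example under `<WebApplicationInfo>`) that must not change.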

---

## Add-in not visible

- **Not in the ribbon:** Check M365 Admin Center → Integrated apps → your
  add-in → Users tab. Is the user (or their group) assigned? Nested groups
  aren't supported.
- **Shows "My Add-ins" but not the ribbon button:** The manifest's `<Hosts>`
  may not include this app. Check both `<Hosts>` lists (top-level and under
  `<VersionOverrides>`).
- **Fresh deploy, been <24h:** Normal. Microsoft's SLA is 24h for first-time
  deployment visibility.
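
The two `<Hosts>` lists spell a host differently: `Name="…"` at the top level,
`xsi:type="…"` under `<VersionOverrides>`. A rough check, assuming
double-quoted attributes and one `<Host>` per line; `host_counts` is a
hypothetical helper:

```bash
# Hypothetical helper: count each host in both <Hosts> lists.
# Workbook = Excel, Document = Word, Presentation = PowerPoint.
# Assumption: one <Host> per line, attribute directly after the tag name.
host_counts() {
  for host in Workbook Document Presentation; do
    # grep -c exits 1 on zero matches but still prints 0.
    top=$(grep -c "<Host Name=\"$host\"" "$1" || true)
    ovr=$(grep -c "<Host xsi:type=\"$host\"" "$1" || true)
    echo "$host top-level=$top overrides=$ovr"
  done
}
```

A host with `top-level=1 overrides=0` fits the "listed but no ribbon button"
symptom, since ribbon commands are declared under `<VersionOverrides>`.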

---

## Sideload a manifest for local debugging

To iterate on a manifest **without going through Admin Center deployment**
(no 24–72h cache wait), point Office at a local manifest file directly. Your
source manifest stays wherever it is on disk; sideloading only adds a local
entry that Office reads on launch. Pick the recipe for the customer's OS.

Use the helper scripts — they read the `<Id>` from the manifest and
install it the right way per platform (macOS: a `<Id>.manifest.xml` file in
each app's `Documents/wef`; Windows: a registry value under
`HKCU:\SOFTWARE\Microsoft\Office\16.0\Wef\Developer` named by the `<Id>`).
Both do direct file/registry writes — **not** `office-addin-dev-settings`.

- macOS install: [`scripts/sideload-addin.sh`](../scripts/sideload-addin.sh)
- Windows install: [`scripts/sideload-addin.ps1`](../scripts/sideload-addin.ps1)
- Remove (either OS): `clear-addin-cache.{sh,ps1}` — see
  [Force a client-side refresh](#force-a-client-side-refresh)

```bash
# macOS — installs directly:
./scripts/sideload-addin.sh ~/path/to/manifest.xml
```

```powershell
# Windows — installs directly:
.\scripts\sideload-addin.ps1 C:\path\to\manifest.xml
```

Sideloading is additive and idempotent, so it installs directly with **no
dry-run** (unlike the destructive `clear-addin-cache`, which stays dry-run
by default). The install names the entry by the add-in `<Id>`, so removal
later is the exact inverse: `clear-addin-cache.sh --id <GUID> --apply` on
macOS, `clear-addin-cache.ps1 -Id <GUID> -Apply` on Windows (the sideload
script prints the precise remove command on completion).

Then **fully quit and reopen** Excel / Word / PowerPoint. Before reopening,
confirm nothing lingers (Task Manager on Windows; `pgrep -f "Microsoft Excel"`
on macOS, `pkill -f` to end a leftover); a backgrounded app won't re-read the
registry or rescan the folder. The add-in appears under **Insert → My
Add-ins** (Windows also shows it on the **Home** tab / **Shared Folder**
group); pin it.

**Notes (both platforms):**
- This is per-user and per-machine — it doesn't touch tenant deployment. It's
  purely for the customer to debug/iterate on their own box.
- A locally sideloaded manifest **wins over** a centrally deployed one with
  the same `<Id>`, so this is also a fast way to test a manifest fix before
  re-uploading to Admin Center.
- Pair this with [browser devtools](#opening-browser-devtools-on-the-add-in)
  to see console/network while iterating.
- If a stale copy keeps loading, also clear the cache — see
  [Force a client-side refresh](#force-a-client-side-refresh).
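
To see whether each app's installed file still matches the manifest you're
editing on macOS, something like the sketch below can help. The containers
live under `~/Library/Containers/com.microsoft.<App>`; `sideload_status` is a
hypothetical helper:

```bash
# Hypothetical helper: compare each app's installed manifest to the source.
sideload_status() {
  manifest=$1
  root=${2:-$HOME/Library/Containers}
  # First <Id> element, tags stripped.
  id=$(grep -o '<Id>[^<]*</Id>' "$manifest" | head -n 1 | sed 's/<[^>]*>//g')
  for app in Excel Word Powerpoint; do
    installed="$root/com.microsoft.$app/Data/Documents/wef/$id.manifest.xml"
    if [ ! -f "$installed" ]; then
      echo "$app: missing"
    elif cmp -s "$manifest" "$installed"; then
      echo "$app: current"
    else
      echo "$app: stale"
    fi
  done
}
```

`stale` suggests re-running `sideload-addin.sh`; `current` with old behavior
points at an app that was never fully quit.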

Microsoft's sideloading references:
- Windows: https://learn.microsoft.com/en-us/office/dev/add-ins/testing/create-a-network-shared-folder-catalog-for-task-pane-and-content-add-ins
- macOS: https://learn.microsoft.com/en-us/office/dev/add-ins/testing/sideload-an-office-add-in-on-mac

---

## Admin consent

If the user sees a sign-in popup that closes immediately or loops, the tenant
hasn't granted admin consent to the Claude app. Run
[`:consent`](consent.md) to generate the consent URL for a Global Admin to
approve. The symptom in error pastes: `user_canceled` in the raw error (the
broker maps any unclassifiable close to that).
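
To check a saved paste for that marker, a minimal sketch (assuming the paste
layout from [Read the error paste](#read-the-error-paste);
`has_user_canceled` is a hypothetical helper):

```bash
# Hypothetical helper: succeed if user_canceled appears after "Raw error:".
# Assumption: "Raw error:" is the last block in the paste.
has_user_canceled() {
  awk '
    /^Raw error:/          { raw = 1; next }
    raw && /user_canceled/ { found = 1 }
    END                    { exit !found }
  ' "$1"
}
```

Treat a match as a hint to check consent, not as proof that it's missing.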

---

## Silent SSO / Entra token failures

- **`AADSTS50194: …not configured as a multi-tenant application` /
  `Use a tenant-specific endpoint`** — your `graph_client_id` (or the
  `entra_scope` resource app) is a single-tenant app, and the add-in build is
  old enough to still request tokens against the `/common` authority. Newer
  builds resolve a tenant-specific authority automatically when
  `graph_client_id` is set. Fix: have users update to the latest add-in
  version. There is no manifest workaround on an old build.
- **`entra_scope requires graph_client_id`** — `entra_scope` was set without
  `graph_client_id`. Custom-scope access tokens must be issued by your own
  Entra app, not the default; set both. The build script also rejects this
  pairing.
- **Silent SSO fails, then an interactive popup works** — expected on first
  run, before a service principal exists in the tenant. Once
  [admin consent](#admin-consent) is granted, the silent path succeeds.
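
The `entra_scope` / `graph_client_id` pairing can be checked from an error
paste. A sketch, assuming both keys appear under `Manifest params:` when they
are set; `entra_pairing_ok` is a hypothetical helper, not the build script's
own check:

```bash
# Hypothetical helper: fail when entra_scope is set without graph_client_id.
# Assumption: set keys are listed, indented, under "Manifest params:".
entra_pairing_ok() {
  awk '
    { sub(/\r$/, "") }                    # tolerate CRLF pastes
    /^Manifest params:/ { m = 1; next }
    /^[^ ]/             { m = 0 }         # next unindented line ends the block
    m && /^ +entra_scope: [^ ]/     { scope = 1 }
    m && /^ +graph_client_id: [^ ]/ { client = 1 }
    END { exit (scope && !client) }
  ' "$1"
}
```

For example: `entra_pairing_ok paste.txt || echo "set graph_client_id too"`.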

---

## Opening browser devtools on the add-in

When you need the WebView's console — JS errors, network tab, the add-in's
debug logs — you have to attach the host OS's browser devtools. The add-in runs
in an embedded WebView with no address bar and no built-in F12, so each OS
has its own recipe.

### macOS (Safari Web Inspector)

Three gates. **Gate 3 is the one everyone misses.**

1. **Office developer extras** — quit the app first, then:
   ```bash
   defaults write com.microsoft.Excel OfficeWebAddinDeveloperExtras -bool true
   defaults write com.microsoft.Powerpoint OfficeWebAddinDeveloperExtras -bool true
   defaults write com.microsoft.Word OfficeWebAddinDeveloperExtras -bool true
   ```
   This makes right-click → **Inspect Element** appear inside the task pane.

2. **Safari Develop menu** — Safari → Settings → Advanced → check *Show
   features for web developers*.

3. **macOS Developer Tools allowlist** (Sonoma and later) — System Settings
   → Privacy & Security → Developer Tools → toggle **Terminal** on. Without
   this, Safari's Develop menu shows *"No Inspectable Applications"* even
   with gates 1 and 2 open.

With the task pane open, either right-click inside it → **Inspect Element**,
or go to Safari → Develop → *[your machine name]* → find the add-in host
(`pivot.claude.ai` in prod, your configured domain otherwise).

**Gotchas:**
- **Office updates silently reset gate 1.** If inspection worked last week
  and doesn't now, re-run the `defaults write`.
- *"No Inspectable Applications"* means gate 3 is missing, or the Office app
  wasn't fully quit before `defaults write`. Run `pkill -f "Microsoft Excel"`,
  re-run the `defaults write`, then relaunch.
- The task pane has to be **open** (not just the app) for it to appear under
  Safari's Develop menu.
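
Since updates reset gate 1, it's worth reading the flag back before chasing
the other gates. A minimal sketch using the same domains and key as gate 1;
`check_gate1` is a hypothetical helper:

```bash
# Hypothetical helper: print the gate 1 flag for each Office app.
check_gate1() {
  for app in Excel Powerpoint Word; do
    # defaults read fails when the key is absent; report that as "unset".
    val=$(defaults read "com.microsoft.$app" OfficeWebAddinDeveloperExtras \
      2>/dev/null || echo unset)
    echo "$app: $val"
  done
}
```

`1` means the gate is open. For anything else, quit that app and re-run its
`defaults write`.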

### Windows (Edge DevTools)

Depends on which WebView engine Office is using. Current M365 on Win10/11
with the WebView2 runtime gets Chromium; older perpetual Office or machines
without the runtime may still be on IE11/Trident.

**WebView2 (Chromium — the common case):**

Right-click inside the task pane → **Inspect**. That's it, no gates. If
right-click doesn't show Inspect, install **Microsoft Edge DevTools
Preview** from the Microsoft Store — it lists all attachable WebView2
targets including Office add-ins. Launch it, find the add-in's URL in the
target list, click to attach.

**IE11/Trident (legacy Office 2019/2021 perpetual):**

Run the IEChooser from an admin PowerShell:
```powershell
& "C:\Windows\SysWOW64\F12\IEChooser.exe"
```
Pick the add-in's page from the list. If the list is empty, the task pane
isn't open yet — open it first, then refresh IEChooser.

Microsoft's walkthrough: https://learn.microsoft.com/en-us/office/dev/add-ins/testing/debug-add-ins-using-devtools-edge-chromium
