# Register your own Entra app

Several manifest configurations require an Entra (Azure AD) app registration in
**your** tenant rather than Anthropic's default multi-tenant app, either because
the token's `aud` must match a resource you control or because your tenant is in
a sovereign cloud where Anthropic's app doesn't exist. This page is the single
set of registration steps; the per-feature docs link here and tell you which
row of the permissions table applies.

You need this when setting any of:

| Manifest key | Why your own app |
|---|---|
| `graph_client_id` (Outlook) | Graph permissions are consented against your app, not Anthropic's |
| `entra_scope` | Access token must be audienced to *your* API resource |
| `gateway_auth_source=entra` | Your gateway (or a Foundry resource) validates a token audienced to itself |
| `graph_cloud` ≠ `global` | Anthropic's app exists only in the commercial cloud |
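
The table can be read as a simple check over your manifest settings. A minimal
sketch, assuming the settings are already parsed into a flat string dictionary.
`global` is the default `graph_cloud` and may be omitted, but the add-in also
auto-detects GCC High and 21Vianet when the key is omitted, so the sketch only
sees a cloud that is set explicitly; `reasons_for_own_app` is a
hypothetical helper, not part of the add-in.

```python
def reasons_for_own_app(manifest: dict) -> list:
    """Hypothetical helper: list the keys that call for your own app registration."""
    reasons = []
    # These two keys need your own app whenever they are set at all.
    for key in ("graph_client_id", "entra_scope"):
        if manifest.get(key):
            reasons.append(key)
    # This key only matters when its value is "entra".
    if manifest.get("gateway_auth_source") == "entra":
        reasons.append("gateway_auth_source")
    # global is the default value and may be omitted.
    if manifest.get("graph_cloud", "global") != "global":
        reasons.append("graph_cloud")
    return reasons


print(reasons_for_own_app({"graph_cloud": "us-gov-high"}))  # ['graph_cloud']
```

An empty list means none of the keys above is set in a way that calls for your own app.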

## Register the app

In the [Entra admin center](https://entra.microsoft.com), go to *App
registrations* → *New registration* and register the app as single-tenant. The
simplest topology is one app acting as both client (the add-in signs in as it)
and resource (your backend validates tokens audienced to it); split it into two
apps if your policy requires that.

### 1. Redirect URIs

*Authentication* → *Add a platform* → **Single-page application** → add
**both**:

| URI | Used by |
|---|---|
| `brk-multihub://pivot.claude.ai` | [NAA broker](https://learn.microsoft.com/office/dev/add-ins/develop/enable-nested-app-authentication-in-your-add-in): desktop Office and Outlook on the web. If it is missing, sign-in fails with `AADSTS50011`. |
| `https://pivot.claude.ai/msal-redirect.html` | SPA fallback: Excel/Word/PowerPoint on Office for the web, which don't inject the NAA bridge. |

Both go under the SPA platform (not Web, not Mobile/desktop).
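
To confirm the platform placement without clicking through the portal, you can
inspect the app's JSON. A minimal sketch, assuming the Microsoft Graph
`application` shape, where each platform (`spa`, `web`, `publicClient`) holds
its own `redirectUris` array; `redirect_uri_problems` is a hypothetical helper.

```python
REQUIRED_SPA_URIS = (
    "brk-multihub://pivot.claude.ai",
    "https://pivot.claude.ai/msal-redirect.html",
)


def redirect_uri_problems(app: dict) -> list:
    """Hypothetical helper: report required URIs that are not under SPA."""

    def uris(platform: str) -> list:
        # Assumption: Graph layout, app[platform]["redirectUris"].
        return (app.get(platform) or {}).get("redirectUris", [])

    problems = []
    for uri in REQUIRED_SPA_URIS:
        if uri in uris("spa"):
            continue
        # Distinguish "added under the wrong platform" from "not added".
        wrong = [p for p in ("web", "publicClient") if uri in uris(p)]
        problems.append(f"{uri}: under {wrong[0]}" if wrong else f"{uri}: missing")
    return problems


app = {
    "spa": {"redirectUris": ["brk-multihub://pivot.claude.ai"]},
    "web": {"redirectUris": ["https://pivot.claude.ai/msal-redirect.html"]},
}
print(redirect_uri_problems(app))
# ['https://pivot.claude.ai/msal-redirect.html: under web']
```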

### 2. Permissions / API setup

What you configure here depends on what the token is for:

| Use case | Configure |
|---|---|
| **Outlook (Graph)** | *API permissions* → *Microsoft Graph* → Delegated → `Mail.ReadWrite`, `Calendars.Read`, `People.Read`, `User.Read`, `offline_access`. |
| **Gateway / bootstrap auth** (`entra_scope`, `gateway_auth_source=entra`) | *Expose an API* → set Application ID URI `api://<app-guid>` → *Add a scope* (e.g. `access_as_user`, admin-consent enabled). Then *API permissions* → *My APIs* → add that scope as a delegated permission (the app to itself, in single-app topology). |
| **Foundry direct, keyless** (`gateway_auth_source=entra` + `azure_resource_name`) | *API permissions* → *Azure Cognitive Services* → Delegated → `user_impersonation`. Skip *Expose an API*: the token is audienced to Azure's `https://cognitiveservices.azure.com`, not your own app, so set `entra_scope=https://cognitiveservices.azure.com/.default`. Also grant each user the **Cognitive Services User** role on the Foundry resource (Azure Portal → resource → *Access control (IAM)*). |
| **Bedrock WIF** (`aws_role_arn`) | No API permissions needed; the ID token alone serves as the web identity. |

In all cases, finish with *API permissions* → **Grant admin consent for
&lt;tenant&gt;**. Without it, every user sees a consent prompt (or is blocked, if
user consent is disabled).
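
The gateway and Foundry rows share `gateway_auth_source=entra`, so it is easy to
pick the wrong one. The sketch below maps manifest settings to the delegated
permissions to add. `graph_client_id` is also set for gateway and Foundry auth,
so the caller says whether the manifest is for Outlook, and
`azure_resource_name` selects the Foundry row over the gateway row;
`required_permissions` is a hypothetical helper.

```python
GRAPH_SCOPES = [
    "Mail.ReadWrite", "Calendars.Read", "People.Read", "User.Read", "offline_access",
]


def required_permissions(manifest: dict, app_guid: str, outlook: bool = False,
                         exposed_scope: str = "access_as_user") -> dict:
    """Hypothetical helper: map each API to the delegated permissions it needs."""
    perms = {}
    # Outlook with your own app: Graph permissions are consented against it.
    if outlook and manifest.get("graph_client_id"):
        perms["Microsoft Graph"] = list(GRAPH_SCOPES)

    entra_auth = manifest.get("gateway_auth_source") == "entra"
    # Foundry direct, keyless: gateway_auth_source=entra + azure_resource_name.
    if entra_auth and manifest.get("azure_resource_name"):
        perms["Azure Cognitive Services"] = ["user_impersonation"]
    elif entra_auth or manifest.get("entra_scope"):
        # Single-app topology: the app requests the scope it exposes.
        perms[f"api://{app_guid}"] = [exposed_scope]

    # Bedrock WIF (aws_role_arn) adds nothing: the ID token is enough.
    return perms


manifest = {
    "entra_sso": "1",
    "graph_client_id": "APP",
    "entra_scope": "api://APP/access_as_user",
    "gateway_auth_source": "entra",
}
print(required_permissions(manifest, "APP"))
# {'api://APP': ['access_as_user']}
```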

### 3. Token version

Only if you set up *Expose an API* above: in the app *Manifest*, set
`"accessTokenAcceptedVersion": 2`. Leave it unset and Entra issues v1.0 access
tokens (`iss` without `/v2.0`, no `preferred_username`), which most JWT
middleware rejects by default.
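
One way to check that the setting took effect is to decode a freshly issued
access token and look at `iss`. A minimal sketch for debugging only: it does not
verify the signature, and `is_v2_token` and the sample token are hypothetical.

```python
import base64
import json


def unverified_claims(token: str) -> dict:
    """Decode the JWT payload WITHOUT verifying it. Debugging only."""
    payload = token.split(".")[1]
    # JWT segments are base64url with the padding stripped; restore it.
    padded = payload + "=" * (-len(payload) % 4)
    return json.loads(base64.urlsafe_b64decode(padded))


def is_v2_token(token: str) -> bool:
    """Hypothetical helper: v2.0 tokens have an issuer ending in /v2.0."""
    return unverified_claims(token).get("iss", "").endswith("/v2.0")


def fake_token(claims: dict) -> str:
    """Build an unsigned placeholder token for the demo."""
    body = base64.urlsafe_b64encode(json.dumps(claims).encode()).rstrip(b"=")
    return f"header.{body.decode()}.signature"


sample = fake_token({"iss": "https://login.microsoftonline.com/TENANT/v2.0"})
print(is_v2_token(sample))  # True
```

Tokens issued before the manifest change keep their old version, so sign in
again before checking.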

## What your backend validates

For `entra_scope` / `gateway_auth_source=entra`, the access token the add-in
sends as `Authorization: Bearer` carries:

| Claim | Expected |
|---|---|
| `iss` | `https://login.microsoftonline.com/<tenant-id>/v2.0` |
| `aud` | your Application ID URI (`api://<app-guid>`) |
| `scp` | the scope(s) you exposed, space-separated |
| JWKS | `https://login.microsoftonline.com/<tenant-id>/discovery/v2.0/keys` |
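
The claim checks can be sketched as follows, assuming your JWT library has
already verified the signature against the JWKS and checked expiry. The sketch
expects the Application ID URI (`api://<app-guid>`) as `aud`, as in the table
above; `claim_errors` is a hypothetical helper and
`access_as_user` is the example scope from step 2.

```python
def claim_errors(claims: dict, tenant_id: str, app_guid: str,
                 required_scope: str = "access_as_user") -> list:
    """Hypothetical helper: name the claims that fail validation.

    Assumption: `claims` comes from a token whose signature and expiry
    were already verified by a JWT library.
    """
    errors = []
    if claims.get("iss") != f"https://login.microsoftonline.com/{tenant_id}/v2.0":
        errors.append("iss")
    # aud must be the Application ID URI.
    if claims.get("aud") != f"api://{app_guid}":
        errors.append("aud")
    # scp is one space-separated string: split it rather than substring-match.
    if required_scope not in claims.get("scp", "").split():
        errors.append("scp")
    return errors


claims = {
    "iss": "https://login.microsoftonline.com/TENANT/v2.0",
    "aud": "api://APP",
    "scp": "access_as_user",
}
print(claim_errors(claims, "TENANT", "APP"))  # []
```

Splitting `scp` matters: a substring test would also accept a scope such as
`access_as_user_readonly`.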

For **Foundry direct keyless** you run no backend; Azure validates the token.
The `aud` is `https://cognitiveservices.azure.com` and `scp` is
`user_impersonation`. Azure checks the signature and audience, then authorizes
the call based on the user's **Cognitive Services User** role on the resource.
You do not configure *Expose an API* or `accessTokenAcceptedVersion` for this
path.

The role must be **Cognitive Services User**, the data-plane role for direct
model inference. It is not *Cognitive Services OpenAI User* (OpenAI models
only), and not *Foundry User* / *Azure AI User* (the renamed role for the
Foundry agent and project plane, which is a different data plane). The
`user_impersonation` permission is a delegated permission for the add-in's
per-user interactive sign-in; it is not a server-side on-behalf-of exchange,
which Azure AI resources do not support.
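
Because the role names are so similar, an exact-match check helps when auditing
a user. A minimal sketch, assuming you have that user's role assignments on the
Foundry resource as JSON objects with a `roleDefinitionName` field (the shape
`az role assignment list` returns); `foundry_role_status` is a hypothetical
helper.

```python
REQUIRED_ROLE = "Cognitive Services User"
LOOKALIKE_ROLES = {"Cognitive Services OpenAI User", "Foundry User", "Azure AI User"}


def foundry_role_status(assignments: list) -> str:
    """Hypothetical helper: classify one user's assignments on the resource."""
    # Assumption: each assignment has a roleDefinitionName field.
    names = {a["roleDefinitionName"] for a in assignments}
    if REQUIRED_ROLE in names:
        return "ok"
    # Call out similarly named roles, which are the likely mix-up.
    wrong = sorted(names & LOOKALIKE_ROLES)
    return f"wrong role: {', '.join(wrong)}" if wrong else "missing"


print(foundry_role_status([{"roleDefinitionName": "Azure AI User"}]))
# wrong role: Azure AI User
```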

## GCC High / DoD / 21Vianet

The steps are the same, but the portal and endpoints differ because apps don't
replicate across Microsoft national clouds.

- **Register at** [`portal.azure.us`](https://portal.azure.us) (US Gov) or
  [`portal.azure.cn`](https://portal.azure.cn) (21Vianet), not the commercial
  portal.
- **Redirect URIs** are unchanged: `brk-multihub://pivot.claude.ai` and
  `https://pivot.claude.ai/msal-redirect.html`. The add-in is served from the
  same domain in every cloud.
- **Manifest**: add `graph_cloud=us-gov-high` (or `us-gov-dod`, `china`) per
  the [sovereign clouds](manifest.md#sovereign--national-clouds-gcc-high-dod-21vianet)
  table.
- **Admin consent URL** uses the sovereign authority (US Gov shown):
  `https://login.microsoftonline.us/<tenant-id>/adminconsent?client_id=<app-id>`
- **Backend validation**: the token's `iss` and JWKS use the sovereign host. For
  US Gov that is the `.us` host:
  `https://login.microsoftonline.us/<tenant-id>/v2.0` and
  `https://login.microsoftonline.us/<tenant-id>/discovery/v2.0/keys`. A
  validator pinned to `.com` rejects every request. The same applies to any AWS
  OIDC identity provider in the chain.
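
Deriving all three URLs from `graph_cloud` avoids pinning a validator to the
wrong host. A minimal sketch, assuming `us-gov-high` and `us-gov-dod` share the
`.us` authority; the `china` host is not listed on this page, so it is left out.
`entra_endpoints` is a hypothetical helper.

```python
AUTHORITY_HOSTS = {
    "global": "login.microsoftonline.com",
    "us-gov-high": "login.microsoftonline.us",
    # Assumption: DoD uses the same US Gov authority.
    "us-gov-dod": "login.microsoftonline.us",
}


def entra_endpoints(graph_cloud: str, tenant_id: str, app_id: str) -> dict:
    """Hypothetical helper: issuer, JWKS, and admin consent URLs for a cloud."""
    if graph_cloud not in AUTHORITY_HOSTS:
        # Fail loudly instead of silently falling back to the .com host.
        raise ValueError(f"no authority host configured for {graph_cloud!r}")
    base = f"https://{AUTHORITY_HOSTS[graph_cloud]}/{tenant_id}"
    return {
        "issuer": f"{base}/v2.0",
        "jwks": f"{base}/discovery/v2.0/keys",
        "admin_consent": f"{base}/adminconsent?client_id={app_id}",
    }


print(entra_endpoints("us-gov-high", "TENANT", "APP")["issuer"])
# https://login.microsoftonline.us/TENANT/v2.0
```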

## Troubleshooting

**`AADSTS50011` (redirect URI mismatch)** — one of the two URIs above is
missing, or was added under the wrong platform (must be SPA).

**`Tag: 9n156` on Outlook for Mac** — the host's auth broker can't complete.
Almost always a sovereign-cloud account hitting an app registered in commercial
(fix: register in `portal.azure.us` and set `graph_cloud`). If the app is
already in the right cloud, check Conditional Access — the deprecated *Require
approved client app* grant blocks NAA. The Correlation Id in the dialog is
resolvable in your Entra sign-in logs, not Anthropic's.

**`AADSTS65001` (consent required)** — *Grant admin consent* wasn't clicked, or
a permission was added after consent was granted (re-grant).
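
To see which permission still lacks consent, compare what the app requests with
what was granted tenant-wide. A minimal sketch, assuming `grants` holds the
Microsoft Graph `oAuth2PermissionGrant` objects for your app and one resource
(space-separated `scope`, `consentType` of `AllPrincipals` for admin consent);
`unconsented_scopes` is a hypothetical helper.

```python
def unconsented_scopes(requested: list, grants: list) -> list:
    """Hypothetical helper: requested scopes with no tenant-wide grant."""
    granted = set()
    # Assumption: grants are already filtered to this app and one resource.
    for grant in grants:
        # "Principal" grants cover a single user, so they are ignored here.
        if grant.get("consentType") == "AllPrincipals":
            granted.update(grant.get("scope", "").split())
    return [scope for scope in requested if scope not in granted]


grants = [{"consentType": "AllPrincipals", "scope": "Mail.ReadWrite User.Read"}]
print(unconsented_scopes(["Mail.ReadWrite", "People.Read"], grants))
# ['People.Read']
```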
