---
description: Export a copy of a user's add-in chat history, skills, MCP registrations, and settings before a machine is rebuilt
---

# Export add-in data

Chat history, uploaded skills, MCP registrations, memory, and settings live in browser
storage **on the user's own machine**. Anthropic does not back up this data and
cannot restore it into the add-in. These scripts make a copy of it.

| Platform | Script |
|---|---|
| macOS | `scripts/export-addin-data.sh` |
| Windows | `scripts/export-addin-data.ps1` |

**Read only.** The scripts read Office's storage and write only to the folder
you name. They never modify, move, or delete anything in Office. Run with no
arguments, they only print what they found.

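```bash
./scripts/export-addin-data.sh                      # macOS: list only, copies nothing
# macOS: export; umask 077 keeps a newly created folder private to this user
(umask 077; ./scripts/export-addin-data.sh --out ~/claude-export)
```

```powershell
.\scripts\export-addin-data.ps1                     # Windows: list only, copies nothing
# Windows: export into the current user's profile
.\scripts\export-addin-data.ps1 -Out "$env:USERPROFILE\claude-export"
```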

## Why reinstalling the add-in doesn't lose anything

The manifest is a **pointer, not a container**. It holds an `<Id>`, a
`<Version>`, and a `<SourceLocation>` URL, but no data. Office reads it,
then opens that URL in an embedded browser (WKWebView on macOS, WebView2 on
Windows). From there the ordinary web rules apply: that browser keys
IndexedDB to the page's **origin** (`scheme://host:port`), exactly as Chrome
or Safari would.

So the ID and the storage live on two different keys:

```
  manifest.xml                       the WebView                storage bucket
  ┌──────────────────────┐           ┌───────────────┐          ┌─────────────┐
  │ <Id>  3499c065-…     │──ignored─╳│               │          │             │
  │ <Version> 1.0.0.11   │──ignored─╳│  loads  URL   │──origin─▶│ IndexedDB   │
  │ <SourceLocation>     │──────────▶│               │          │  for that   │
  │   https://host/…     │           └───────────────┘          │   origin    │
  └──────────────────────┘                                      └─────────────┘
         ▲                                                             ▲
         │ replaced / deleted / re-ID'd / version-bumped               │
         └──── none of this reaches ───────────────────────────────────┘
```

Deleting a manifest is like deleting a bookmark: the site's cookies don't go
with it. Install a new manifest that points at the same URL and the same
bucket is waiting, because the ID it carries plays no part in the lookup.

You can see this directly: a pilot manifest and a production manifest with
**different `<Id>`s** that both point at `https://pivot.claude.ai` share one
store, because the origin is the same. The add-in ID appears nowhere in the
storage path.

So all of these keep the history in place, with nothing to do:

- replacing the manifest with a new one
- deleting the manifest, or uninstalling and reinstalling
- moving between a sideloaded manifest and the store listing
- a version bump, or a fresh `<Id>` to dodge the Admin Center cache

What **does** move the data is a change to the origin or to the profile
holding it:

| Change | Effect |
|---|---|
| Add-in served from a new host, or `https`→`http`, or a different port | New origin → new empty bucket. The old one still exists but nothing reads it. |
| Machine rebuilt, or the browser profile wiped | Gone. Anthropic cannot restore it. |
| Windows: Office signed into a different account | Different profile path → different bucket. Reversible — sign back in. |
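Before swapping manifests, you can check whether the first row of that table
applies by comparing origins. This is a minimal sketch, assuming an XML manifest
whose URL sits in `<SourceLocation DefaultValue="…">` on a single line; the
function names are hypothetical and are not part of the export scripts.

```bash
# origin_of URL: print scheme://host:port, filling in the default port.
# Assumption: a plain http(s) URL with no user:pass@ part and no IPv6 literal.
origin_of() (
  url=$(printf '%s' "$1" | tr '[:upper:]' '[:lower:]')
  scheme=${url%%://*}
  rest=${url#*://}
  hostport=${rest%%[/?#]*}          # drop path, query, and fragment
  case $hostport in
    *:*) host=${hostport%:*}; port=${hostport##*:} ;;
    *)   host=$hostport
         if [ "$scheme" = https ]; then port=443; else port=80; fi ;;
  esac
  printf '%s://%s:%s\n' "$scheme" "$host" "$port"
)

# manifest_origin FILE: origin of the first SourceLocation with a DefaultValue.
# Assumption: the element and its attribute are on one line.
manifest_origin() (
  url=$(sed -n 's/.*<SourceLocation[^>]*DefaultValue="\([^"]*\)".*/\1/p' "$1" | head -n 1)
  [ -n "$url" ] || { echo "no SourceLocation URL in $1" >&2; exit 2; }
  origin_of "$url"
)

# same_bucket OLD NEW: succeed when both manifests resolve to one origin.
# <Id> and <Version> are never read, mirroring how the browser ignores them.
same_bucket() (
  a=$(manifest_origin "$1") || exit 2
  b=$(manifest_origin "$2") || exit 2
  [ "$a" = "$b" ]
)
```

Usage: `same_bucket old.xml new.xml && echo "history carries over"`. The check
only sees the URL written in the manifest; if that page redirects to another
host, the origin it lands on is the one that owns the storage.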

## When you need this

Export when the machine or the storage location is about to change:

| Situation | Why |
|---|---|
| A PC or Mac is being rebuilt, reimaged, or handed to someone else | Anthropic cannot restore this data. |
| Clearing the Office add-in cache on **Windows** | The add-in's storage lives inside the `Wef` folder, so "delete the Wef folder" removes chat history too. On macOS these are separate trees and clearing the cache is harmless. |
| Roaming-profile / FSLogix cleanup, or Edge policies like `ClearBrowsingDataOnExit` | Wipes the browser profile the add-in stores into. |
| Old conversations matter | History keeps the 50 most recent chats per app, and drops the oldest automatically when storage runs low. |
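In a rebuild checklist it helps to make the export a gate, so nothing
destructive runs after an empty copy. One way to sketch that on macOS;
`export_and_check` is a hypothetical wrapper, while `--out` and the
`claude-chat-history` folder name come from this page.

```bash
# export_and_check SCRIPT OUT_DIR (hypothetical wrapper, macOS layout)
# Runs the export privately, then fails unless chat history was copied.
export_and_check() (
  script=$1
  out=$2
  umask 077                              # only affects folders created now
  "$script" --out "$out" || exit 1
  found=$(find "$out" -type d -name claude-chat-history | wc -l | tr -d ' ')
  if [ "$found" -eq 0 ]; then
    echo "no chat history found in $out" >&2
    exit 1
  fi
  echo "$found chat history store(s) exported"
)
```

Usage: `export_and_check ./scripts/export-addin-data.sh ~/claude-export`. A user
who has never chatted in the add-in may fail this check legitimately, so treat a
failure as a reason to look, not as proof of a broken export.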

## What is in the export

The export is a plain folder tree, grouped by Office app (macOS) or signed-in
account (Windows), then by origin. On macOS it looks like this:

```
claude-export/
└── Excel/                            macOS groups by app — each Office app has
    ├── pivot.claude.ai/              its own sandbox, so each keeps separate history
    │   ├── claude-chat-history/
    │   ├── claude-local-skills/
    │   ├── claude-mcp-gateways/
    │   ├── claude-memory/
    │   └── local-storage/            settings, sign-in credentials, onboarding + terms
    └── addins.contoso.com_8443/      a non-default port is kept in the name:
        └── …                         :8443 is a different origin, so a different store
```

Windows groups by signed-in Office account instead of by app, and its
localStorage is one store shared by every origin on that profile, so it is
copied whole and sits beside the origin folders:

```
claude-export\
└── <guid>_ADAL__2\                    the Office account (see "Putting data back")
    ├── pivot.claude.ai\
    │   └── https_pivot.claude.ai_0.indexeddb.leveldb\
    ├── addins.contoso.com_8443\
    └── Local Storage\                 ⚠ whole profile store — ALL origins, not
        └── leveldb\                     just Claude's. Chromium cannot split it.
```

That last folder is the one exception to "only Claude's data". On Windows,
localStorage (settings, sign-in credentials, the inference config, the
onboarding and terms-accepted flags) is a single LevelDB per profile shared by
every origin, so it cannot be filtered down to one add-in. It is copied whole
rather than dropped, and its size is printed on every run, including the
no-argument preview. If that is unacceptable under your data policy, delete
`Local Storage` from the export; everything else is Claude-only. On macOS
localStorage *is* per-origin, so there it appears as a `local-storage/` folder
inside each origin and contains nothing from other sites.
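Removing the shared store from a Windows export might look like the sketch
below, assuming you run it from a POSIX shell (Git Bash, or a Mac or Linux
machine the export was copied to). `drop_local_storage` is a hypothetical
helper, and its path guard is a precaution added here, not something the
scripts provide.

```bash
# drop_local_storage EXPORT_DIR (hypothetical helper)
# Deletes <account>/Local Storage from an export and prints each path removed.
drop_local_storage() (
  root=$(cd "$1" && pwd -P) || exit 2
  # Guard: refuse anything that looks like Office's live storage.
  case $root in
    *Wef*|*EBWebView*) echo "refusing: $root is not an export folder" >&2; exit 2 ;;
  esac
  # Depth 2 is exactly <export>/<account>/Local Storage in the layout above.
  find "$root" -mindepth 2 -maxdepth 2 -type d -name 'Local Storage' \
    -print -prune -exec rm -rf {} +
)
```

The origin folders are left untouched, so Claude's IndexedDB data stays in the
export.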

Both layouts are **relabelled for readability, not a path mirror**: the real
locations are nested under salted hashes (macOS) or `…\2\[n]\EBWebView\Default\`
(Windows). Copying the export back over those paths will not work; see
[Putting data back](#putting-data-back).

The export contains conversation text, and it **contains the add-in's sign-in
credentials**, because they sit in the same local storage the scripts copy. It
also holds the connector tokens in the `claude-mcp-gateways` database, which is
its own folder on macOS and sits inside the `.indexeddb.leveldb` folder on
Windows. Deleting the local storage folder from the export therefore does not
remove every credential. On Windows the `Local Storage` folder is the whole
profile's store, so it also holds whatever other add-ins and sites keep there,
which can include their credentials. On a rebuilt machine the user signs in
again regardless.
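For a security review, a read-only listing of the folders named above can be
enough. This sketch assumes the two export layouts shown on this page;
`credential_dirs` is a hypothetical name.

```bash
# credential_dirs EXPORT_DIR (hypothetical helper, read only)
# Lists folders that can hold credentials, for either export layout:
#   local-storage, claude-mcp-gateways      macOS
#   Local Storage, *.indexeddb.leveldb      Windows
credential_dirs() {
  find "$1" -type d \( -name local-storage -o -name claude-mcp-gateways \
    -o -name 'Local Storage' -o -name '*.indexeddb.leveldb' \) -prune -print |
    LC_ALL=C sort
}
```

On Windows the `.indexeddb.leveldb` entry is part of the origin's IndexedDB store,
so deleting it to remove the connector tokens would remove that origin's chat
history from the export too.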

Treat an export folder as a secret. The scripts set no permissions of their
own, so the copy is only as private as the folder you write it to. Keep it
somewhere only the people who need it can read, not in a shared location. The
defaults are more open than they look:

- a folder created directly under `C:\` is readable by every user of that PC
- a new folder directly in a macOS home folder is readable by every local
  account on that Mac, which is why the macOS example runs under `umask 077`
- a folder that already exists keeps the permissions it has

The example paths are inside the user's profile on that device. Before a
rebuild, reimage, or profile cleanup, move the export off the device to storage
only the people who need it can read, or it is wiped along with the original.
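On macOS, auditing an existing folder and packing it for transfer could look
like this minimal sketch. It assumes ordinary Unix mode bits (it does not
inspect ACLs), and both function names are hypothetical.

```bash
# exposed_entries DIR: list anything group- or world-readable (mode bits only).
exposed_entries() {
  find "$1" ! -type l \( -perm -040 -o -perm -004 \) -print
}

# pack_export DIR ARCHIVE: lock DIR down, then write an owner-only tarball.
pack_export() (
  src=$1
  archive=$2
  # An existing file would keep its old permissions, so refuse to overwrite.
  [ ! -e "$archive" ] || { echo "$archive already exists" >&2; exit 2; }
  chmod -R go-rwx "$src" || exit 1
  umask 077
  tar -czf "$archive" -C "$(dirname "$src")" "$(basename "$src")"
)
```

The tarball is compressed, not encrypted, and file systems such as exFAT do not
store these mode bits, so the destination still has to be access-controlled.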

### Checking an export is complete

On macOS the stores are SQLite, so run the same query against the original and
the copy, then compare the results:

```bash
sqlite3 <path>/IndexedDB.sqlite3 'SELECT sum(length(value)) FROM Records;'
```

Matching totals means the copy is whole. Note that `PRAGMA integrity_check`
and `SELECT count(*)` both fail with **`no such collation sequence: IDBKEY`**
— WebKit registers that collation at runtime and the `sqlite3` CLI has no way
to. That error says nothing about the copy; it appears on the *original* file
too. Don't read it as corruption.
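The two-sided comparison can be wrapped up as below. This is a sketch, assuming
the Office app is closed so the original is not changing underneath the query;
the function names are hypothetical, and `-readonly` is added so the CLI does
not write to the original database.

```bash
# record_total DB: total length of all stored values (the query above).
record_total() {
  sqlite3 -readonly "$1" 'SELECT sum(length(value)) FROM Records;'
}

# compare_store ORIGINAL COPY: exit 0 on match, 1 on mismatch, 2 on error.
compare_store() (
  for f in "$1" "$2"; do
    [ -f "$f" ] || { echo "missing: $f" >&2; exit 2; }
  done
  a=$(record_total "$1") || exit 2
  b=$(record_total "$2") || exit 2
  # sum() over an empty table prints nothing, so show that as 0.
  if [ "$a" = "$b" ]; then
    echo "match: ${a:-0}"
  else
    echo "MISMATCH: original ${a:-0}, copy ${b:-0}"
    exit 1
  fi
)
```

Run it once per database folder. Equal totals catch truncated or missing
records, but they are a size check rather than a content checksum.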

## Putting data back

The scripts do not do this, on purpose. Writing into Office's storage risks
damaging a working setup, and the right move depends on why the data went
missing. Keep the export: it is your copy if the data on the device is lost.
Anthropic support cannot restore it into the add-in for you, and there are no
published steps for loading an export back in. If the earlier store is still on
a Windows PC, see
[Restore the earlier store on Windows](https://claude.com/docs/office-agents/data-storage#restore-the-earlier-store-on-windows).

One case is worth checking first, because it needs no recovery at all. On
Windows the storage path includes the **signed-in Office account**:

```
%LOCALAPPDATA%\Microsoft\Office\16.0\Wef\webview2\<account>\2\[n]\EBWebView\
```

A GUID ending in `_ADAL` is a work or school account; one ending in `_LiveId`
is a personal Microsoft account. If Office is signed into a different account
from the one the chats were created under, the add-in reads a different folder
and the history looks gone. **Signing back into the original account brings it
back on its own, with no copying needed.** Run the export script with no
arguments to see which account folders exist on the machine; it labels each one.
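If all you have is an export that was already copied off the PC, the same
suffix rule can tell you which kind of account each folder came from. A minimal
sketch, assuming export folders carry a `__…` tail as in `<guid>_ADAL__2`;
`label_accounts` is a hypothetical helper, not the script's own labelling code.

```bash
# label_accounts DIR (hypothetical helper): print "<folder><TAB><kind>".
# Assumption: export folder names may end in an extra __<n> tail.
label_accounts() (
  for dir in "$1"/*/; do
    [ -d "$dir" ] || continue            # no subfolders: the glob stays literal
    name=$(basename "$dir")
    case $name in
      *_ADAL|*_ADAL__*)     kind='work or school' ;;
      *_LiveId|*_LiveId__*) kind='personal' ;;
      *)                    kind='unknown' ;;
    esac
    printf '%s\t%s\n' "$name" "$kind"
  done
)
```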

## Where the data lives

Point a skeptical admin at the folder: its layout can be inspected without
running anything. Both scripts also print these paths in their `--help` /
`Get-Help` output.

**Windows** — paste into File Explorer:

```
%LOCALAPPDATA%\Microsoft\Office\16.0\Wef\webview2
```

Then `<account>\2\[n]\EBWebView\Default\IndexedDB\`, where folders are named
after the origin, e.g. `https_pivot.claude.ai_0.indexeddb.leveldb`.
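The folder name follows a `scheme_host_port` pattern, with `0` standing in for
the scheme's default port. To work out which folder a given add-in URL should
map to, a small sketch under that assumption (`idb_folder_for` is a
hypothetical name):

```bash
# idb_folder_for URL: expected WebView2 IndexedDB folder name for that origin.
# Assumptions: lowercase http(s) URL, no IPv6 literal, default port written as 0.
idb_folder_for() (
  scheme=${1%%://*}
  rest=${1#*://}
  hostport=${rest%%/*}
  host=${hostport%:*}
  case $hostport in
    *:*) port=${hostport##*:} ;;
    *)   port=0 ;;
  esac
  # An explicit default port names the same origin as no port at all.
  case $scheme:$port in
    https:443|http:80) port=0 ;;
  esac
  printf '%s_%s_%s.indexeddb.leveldb\n' "$scheme" "$host" "$port"
)

idb_folder_for https://pivot.claude.ai   # https_pivot.claude.ai_0.indexeddb.leveldb
```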

**macOS** — per-app sandbox container, so each app has its own history:

```
~/Library/Containers/com.microsoft.Excel/Data/Library/WebKit/WebsiteData/Default
```

Each subfolder is one origin, named with a salted hash; read the plaintext
`origin` file inside to see which. Chat history is
`IndexedDB/<uppercase SHA-256 of "claude-chat-history">`. `shasum` prints
lowercase hex, so uppercase it to match the folder name:
`printf 'claude-chat-history' | shasum -a 256 | tr a-f A-F`.
