---
description: Generate the add-in manifest XML with your cloud config baked in
---

# Generate add-in manifest

The script fetches the canonical manifest and appends your config to the
taskpane URL. Sensitive settings (`gateway_token`, `azure_api_key`,
`google_client_secret`, `otlp_headers`, `inference_headers`, `mcp_servers`) go
in the URL fragment, after `#`; all other settings are query parameters.
Regenerate and redeploy any manifest built with an earlier version of the
script.

Outlook uses a separate template because Microsoft's `MailApp` schema is
distinct from the `TaskPaneApp` schema that Excel/Word/PowerPoint share. Ask
which apps they're deploying and generate one file per host.

| Host arg | Apps | Template |
|---|---|---|
| `office` | Excel, Word, PowerPoint | `pivot.claude.ai/manifest.xml` |
| `outlook` | Outlook (mail + calendar) | `pivot.claude.ai/manifest-outlook-3p.xml` |
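
A minimal sketch of how keys split between the query string and the fragment,
useful for predicting what the generated taskpane URL should look like. The
`place_config` helper, the base URL, and the values are hypothetical, and URL
encoding is left out; this is not the script's code.

```bash
# Hypothetical helper: sensitive keys go after '#', the rest after '?'.
# Assumption: values are already URL-safe (no encoding is done here).
place_config() {
  local base=$1 query= fragment= pair
  shift
  for pair in "$@"; do
    case "${pair%%=*}" in
      gateway_token|azure_api_key|google_client_secret|otlp_headers|inference_headers|mcp_servers)
        fragment="${fragment:+$fragment&}$pair" ;;
      *)
        query="${query:+$query&}$pair" ;;
    esac
  done
  printf '%s%s%s\n' "$base" "${query:+?$query}" "${fragment:+#$fragment}"
}

# Hypothetical base URL and values.
place_config https://example.com/taskpane.html \
  gcp_region=my-region google_client_secret=s3cret auto_connect=0
# https://example.com/taskpane.html?gcp_region=my-region&auto_connect=0#google_client_secret=s3cret
```

Browsers don't include the fragment in HTTP requests, so values after `#`
aren't sent to the server hosting the page. They are still readable by anyone
who has the manifest file.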

## Keys by cloud

Prompt only for the keys their cloud path needs. Don't ask for all of them.

| Cloud | Keys |
|---|---|
| Vertex | `gcp_project_id` `gcp_region` `google_client_id` `google_client_secret` |
| Bedrock | `aws_role_arn` `aws_region`, plus `entra_sso=1` (see [Entra SSO](#entra-sso)) |
| Foundry | `azure_resource_name` `azure_api_key` — or keyless: `azure_resource_name` + Entra (see [Foundry keyless](#use-the-entra-token-for-foundry-keyless)) |
| Gateway | `gateway_url` `gateway_token` `gateway_auth_header` `gateway_api_format` |
| Gateway (`gateway_api_format=vertex`) | also `gcp_project_id` `gcp_region` |

## Outlook — Microsoft Graph

Outlook reads the user's mailbox and calendar via Microsoft Graph, which
requires a one-time tenant-wide admin consent regardless of which cloud serves
the model. Run [consent](consent.md#outlook--microsoft-graph-consent) before
deploying — otherwise every user hits "Need admin approval" on first open.

If their policy forbids consenting to a third-party app, prompt for
`graph_client_id` (their own single-tenant Entra app's client ID with
Mail.ReadWrite, Calendars.Read, People.Read, User.Read, offline_access
delegated permissions and admin consent granted). Otherwise leave it unset and
the add-in uses Anthropic's multi-tenant app.

## Sovereign / national clouds (GCC-High, DoD, 21Vianet)

The add-in auto-detects the tenant's national cloud at sign-in (from the
authority host Office reports) and resolves the matching Graph + Entra
endpoints, so most sovereign tenants need **no cloud config**. The only
required step is bringing your own Entra app via `graph_client_id` —
Anthropic's multi-tenant app exists only in the commercial cloud; see
[entra-app](entra-app.md#gcc-high--dod--21vianet) for the registration steps in
the Azure Government / 21Vianet portals. A GCC-High Outlook manifest needs
nothing beyond the usual keys:

```bash
node "${CLAUDE_PLUGIN_ROOT}/scripts/build-manifest.mjs" outlook manifest-outlook.xml \
  <provider keys> entra_sso=1 graph_client_id=<your-app-guid>
```

### When to set `graph_cloud`

The cloud is configured as a single enum value — never a URL. Each value maps
to the fixed Graph + Entra endpoint pair from Microsoft's
[national-cloud deployments](https://learn.microsoft.com/graph/deployments)
inside the add-in.

| Tenant | `graph_cloud` | Notes |
|---|---|---|
| Commercial or GCC | `global` | default; may be omitted |
| GCC High | `us-gov-high` | auto-detected; set explicitly to pin it in the reviewed manifest |
| US Gov DoD | `us-gov-dod` | **always required** — DoD shares an authority host with GCC High, so auto-detect picks GCC High |
| China (21Vianet) | `china` | auto-detected; set explicitly to pin it |

A DoD Outlook manifest:

```bash
node "${CLAUDE_PLUGIN_ROOT}/scripts/build-manifest.mjs" outlook manifest-outlook.xml \
  <provider keys> entra_sso=1 graph_client_id=<your-app-guid> graph_cloud=us-gov-dod
```

The build script enforces the same rules the add-in does at load: an
unrecognized value is a hard error, and any non-global `graph_cloud` requires
`graph_client_id` (without one, sign-in fails with an opaque AADSTS700016).
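
Those two rules can be sketched as a quick pre-check. `check_graph_cloud` and
its error messages are hypothetical; the build script remains the authority.

```bash
# Hypothetical pre-check. Args: graph_cloud (empty = global), graph_client_id.
check_graph_cloud() {
  local cloud=${1:-global} client_id=${2:-}
  case "$cloud" in
    global)
      return 0 ;;
    us-gov-high|us-gov-dod|china)
      # Anthropic's app exists only in the commercial cloud.
      if [ -n "$client_id" ]; then return 0; fi
      echo "graph_cloud=$cloud requires graph_client_id" >&2 ;;
    *)
      echo "unrecognized graph_cloud: $cloud" >&2 ;;
  esac
  return 1
}

# Fails: a DoD tenant with no app of its own.
check_graph_cloud us-gov-dod "" || echo "fix before building"
```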

`graph_cloud` also governs the Entra SSO authority for Word/Excel/PowerPoint —
they share the auth path — so include it in the `office` manifest too if you
set it.

**Bedrock / WIF note:** a `.us`-issued idToken has issuer
`https://login.microsoftonline.us/{tenant}/v2.0` — your AWS OIDC identity
provider must be configured with that issuer, not the `.com` one.
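
A minimal sketch for deriving the issuer from the cloud value, assuming v2.0
tokens. `entra_issuer` and the tenant ID are hypothetical, and it covers only
the commercial and US Gov clouds.

```bash
# Hypothetical helper: print the v2.0 issuer URL for a cloud + tenant ID.
entra_issuer() {
  local cloud=$1 tenant=$2 host
  case "$cloud" in
    global) host=login.microsoftonline.com ;;
    # GCC High and DoD share one authority host.
    us-gov-high|us-gov-dod) host=login.microsoftonline.us ;;
    *) echo "cloud not covered by this sketch: $cloud" >&2; return 1 ;;
  esac
  printf 'https://%s/%s/v2.0\n' "$host" "$tenant"
}

# Hypothetical tenant ID.
entra_issuer us-gov-high 00000000-0000-0000-0000-000000000000
# https://login.microsoftonline.us/00000000-0000-0000-0000-000000000000/v2.0
```

The printed value is what goes in `--url` for
`aws iam create-open-id-connect-provider`.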

## Entra SSO

`entra_sso=1` makes the add-in acquire an Entra ID token at startup. Set it
when your deployment needs the user's Microsoft identity: Bedrock uses the
token as the STS web identity, the bootstrap endpoint receives it as Bearer
auth, and per-user attrs ([update-user-attrs](update-user-attrs.md)) ride
inside it as `extn.*` claims.

**Admin consent is a prerequisite.** Without it, every user hits a Microsoft
consent dialog on first open. Run [consent](consent.md) first so
`entra_sso=1` is silent for your users.

If you don't need Entra — static gateway config, Vertex with Google OAuth —
leave it off. Users won't see a Microsoft prompt for a setup that doesn't
involve Microsoft.

**Bring your own Entra app.** By default the token is requested as Anthropic's
multi-tenant app (`c2995f31-…`), so its `aud` claim is that GUID. If your
bootstrap endpoint or token-exchange service requires `aud` to match an app
registered in *your* tenant, set `graph_client_id=<your-app-guid>`. See
[entra-app](entra-app.md) for the registration steps (redirect URIs, API setup,
admin consent). [consent](consent.md) covers Anthropic's default app only.

**Send an access token instead of the ID token.** With `graph_client_id` alone
the add-in still sends an *ID token* to your bootstrap endpoint — `aud` is your
app's GUID, but there's no `scp` claim. If your endpoint is a standard OAuth2
protected resource that validates `aud` + `scp`, or an RFC 8693 token-exchange
service, set `entra_scope=api://<your-app-guid>/<scope>` and the add-in
requests an *access token* for that scope instead. The Bearer it sends carries
`aud` = your API's App ID URI and `scp` = the granted scope. In Entra, on your
app registration: **Expose an API** (Application ID URI `api://<guid>`), add a
scope such as `access_as_user`, and grant the same app delegated permission to
it, then grant admin consent for the tenant. In the app manifest, set
`accessTokenAcceptedVersion: 2` so the issued token uses v2.0 claims
(`iss = login.microsoftonline.com/<tid>/v2.0`, `azp`, `preferred_username`);
leave it unset and you get v1.0 tokens, which your validator may reject.
`/.default` (requests all consented scopes) also works.
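
To see which kind of token actually reaches your endpoint, decode its payload
and read `aud`, `scp`, `iss`, and `ver`. A minimal sketch, assuming you have
captured a test Bearer and that `base64 -d` is available; `jwt_claims` is a
hypothetical helper.

```bash
# Hypothetical debugging helper: print a JWT's payload JSON.
# It does NOT verify the signature, so never use it for authorization.
jwt_claims() {
  local payload
  # The payload is the second dot-separated segment, in base64url.
  payload=$(printf '%s' "$1" | cut -d. -f2 | tr '_-' '/+')
  # JWTs drop base64 padding; restore it to a multiple of 4 characters.
  while [ $(( ${#payload} % 4 )) -ne 0 ]; do payload="$payload="; done
  printf '%s' "$payload" | base64 -d
}
```

Run it as `jwt_claims "$TOKEN"`. A missing `scp` suggests the ID token is still
being sent; `"ver":"1.0"` suggests the token version setting hasn't taken
effect.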

**Multiple scopes.** `entra_scope` accepts a comma- or whitespace-separated
list — `entra_scope=api://<guid>/use_llm,api://<guid>/admin`. All scopes must
target the **same resource**: one access token has one `aud`, so MSAL cannot
mint a token spanning two APIs (`api://torii/x,api://other/y` will fail or
silently honor only one). The Bearer's `scp` claim is the space-joined list.
If you need every consented scope, prefer `/.default` over enumerating them.
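
A minimal sketch for catching a mixed-resource list before deploying, assuming
each scope's resource is everything before its last `/`.
`scopes_share_resource` is a hypothetical helper, not part of the build script.

```bash
# Hypothetical check: succeed only if every scope names the same resource.
# Assumption: resource = scope string minus its final '/segment'.
scopes_share_resource() {
  local count
  count=$(printf '%s\n' "$1" | tr ', \t' '\n\n\n' |
    sed -e '/^$/d' -e 's|/[^/]*$||' | sort -u | wc -l)
  [ "$count" -eq 1 ]
}

scopes_share_resource 'api://torii/x,api://other/y' || echo "scopes span two APIs"
# scopes span two APIs
```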

`entra_scope` requires `graph_client_id`. The build script enforces *that
pairing* but not the scope string itself: any non-blank value is accepted and
Entra validates the syntax at sign-in (a malformed scope surfaces as an
`AADSTS` error, not a build failure). Both keys are manifest-only: the add-in
needs them to initialize Nested App Authentication (NAA) *before* it can read
extension attrs or call your bootstrap endpoint, so neither can arrive through
those layers. Leave `entra_scope` unset and the ID token is sent.

## Use the Entra token as your gateway credential

If your gateway already validates Entra JWTs (`aud` + `scp` against your own
API resource), you don't need a separate `gateway_token` or a bootstrap hop —
set `gateway_auth_source=entra` and the add-in sends the Entra access token it
acquired above directly as `Authorization: Bearer` on every gateway call, and
silently re-acquires it before expiry. The end-user experience is zero-input
SSO: open the add-in, start chatting.

```bash
node "${CLAUDE_PLUGIN_ROOT}/scripts/build-manifest.mjs" office manifest.xml \
  gateway_url=https://llm-gateway.your-org.example \
  entra_sso=1 \
  graph_client_id=<client-app-guid> \
  entra_scope=api://<resource-app-guid>/access_as_user \
  gateway_auth_source=entra
```

`gateway_auth_source=entra` requires `entra_scope` (and therefore
`graph_client_id` and `entra_sso=1`); the build script enforces this. It
implies `gateway_auth_header=authorization`, so you can omit that key. Don't
also set `gateway_token` — it's ignored, and the script warns.
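
The dependency chain between these keys can be sketched as a pre-check over
the same `key=value` arguments. `check_entra_chain` and its messages are
hypothetical; the build script's own checks and wording may differ.

```bash
# Hypothetical pre-check of the Entra key dependencies.
check_entra_chain() {
  local sso= client= scope= via_entra= token= pair
  for pair in "$@"; do
    case "$pair" in
      entra_sso=1) sso=1 ;;
      graph_client_id=?*) client=1 ;;
      entra_scope=?*) scope=1 ;;
      gateway_auth_source=entra) via_entra=1 ;;
      gateway_token=?*) token=1 ;;
    esac
  done
  if [ -n "$via_entra" ] && { [ -z "$scope" ] || [ -z "$sso" ]; }; then
    echo "gateway_auth_source=entra needs entra_scope and entra_sso=1" >&2
    return 1
  fi
  if [ -n "$scope" ] && [ -z "$client" ]; then
    echo "entra_scope needs graph_client_id" >&2
    return 1
  fi
  # Redundant token: warn only, since it is ignored rather than invalid.
  if [ -n "$via_entra" ] && [ -n "$token" ]; then
    echo "warning: gateway_token is ignored" >&2
  fi
  return 0
}

# Fails: no entra_scope.
check_entra_chain entra_sso=1 gateway_auth_source=entra || echo "fix before building"
```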

## Use the Entra token for Foundry (keyless)

Foundry direct normally takes the resource's static `azure_api_key`. To drop the
key and have each user authenticate with their own Entra identity, set
`gateway_auth_source=entra` alongside `azure_resource_name` and leave
`azure_api_key` out. The scope targets Azure's Cognitive Services resource, not
an API you expose:

```bash
node "${CLAUDE_PLUGIN_ROOT}/scripts/build-manifest.mjs" office manifest.xml \
  azure_resource_name=<your-foundry-resource> \
  entra_sso=1 \
  graph_client_id=<your-app-guid> \
  entra_scope=https://cognitiveservices.azure.com/.default \
  gateway_auth_source=entra
```

The add-in acquires an access token audienced to `cognitiveservices.azure.com`
and sends it as `Authorization: Bearer` on every Foundry call, re-acquiring it
before expiry. Azure validates the token, then checks that the user holds the
**Cognitive Services User** role on the resource — no key is stored anywhere.
The Entra app needs the Azure Cognitive Services `user_impersonation` delegated
permission (not a self-exposed API); see [entra-app](entra-app.md). If both
`azure_api_key` and `gateway_auth_source=entra` are present, the key is ignored.
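
One way to grant that role, sketched with the Azure CLI. It assumes a signed-in
`az` session with rights to assign roles and that access is managed through an
Entra group; `grant_foundry_access` and its arguments are hypothetical.

```bash
# Hypothetical helper. Args: group object ID, resource group, resource name.
# Assumption: access is granted to an Entra group, not to individual users.
grant_foundry_access() {
  local group_id=$1 resource_group=$2 resource_name=$3 scope
  # Look up the full ARM resource ID to scope the assignment to this resource.
  scope=$(az cognitiveservices account show \
    --name "$resource_name" --resource-group "$resource_group" \
    --query id --output tsv) || return 1
  az role assignment create \
    --assignee-object-id "$group_id" --assignee-principal-type Group \
    --role "Cognitive Services User" --scope "$scope"
}
```

Call it as `grant_foundry_access <group-object-id> <resource-group> <your-foundry-resource>`.
Scoping to the resource ID avoids granting access to every Cognitive Services
resource in the subscription.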

**Why `cognitiveservices.azure.com`, not `ai.azure.com`.** The add-in signs each
user in through Nested App Authentication against your Entra app, and that
per-user *delegated* flow pairs with the app's Azure Cognitive Services
`user_impersonation` permission, whose audience is
`https://cognitiveservices.azure.com`. This is the same scope Claude Desktop's
Foundry sign-in uses, so an Entra app already registered for Desktop works
unchanged. Microsoft's SDK and managed-identity docs use `https://ai.azure.com/.default`
instead; a Foundry resource accepts both audiences, but that scope belongs to the
credential-based SDK flow (`DefaultAzureCredential`, `az login`, service
principal), which doesn't use an app-registration delegated permission. For the
add-in's per-user sign-in, use `cognitiveservices.azure.com/.default`.

**Entra setup:** see [entra-app](entra-app.md). When the Entra token is your
gateway credential, use the *Gateway / bootstrap auth* row of the permissions
table, plus the
[backend validation](entra-app.md#what-your-backend-validates) section for the
`iss`/`aud`/`scp`/JWKS values your gateway should check. GCC High / DoD
deployments are covered in the
[same doc](entra-app.md#gcc-high--dod--21vianet).

## Bootstrap endpoint

`bootstrap_url` points to an HTTPS endpoint you host. At startup the add-in
fetches per-user JSON from it — provider keys, `mcp_servers`, `skills` — and
the response overrides manifest values for that user. The add-in fetches the URL
exactly as written.

See [bootstrap](bootstrap.md) for the request/response contract, JWT
validation, and handler scaffolding.

## MCP servers

`mcp_servers` is a JSON array of customer-hosted MCP servers the add-in
connects to directly. Each entry is `{url, label, headers?, discover?}` —
`headers` present means static auth; absent triggers OAuth discovery. `url` and
`headers` values interpolate other config keys via `{{gateway_url}}`-style
templates.

Setting it here applies one list org-wide; per-user lists belong in
[bootstrap](bootstrap.md#mcp_servers), which also has the full schema. The
value is JSON inside a shell arg — single-quote it:

```bash
mcp_servers='[{"url":"{{gateway_url}}/deepwiki/mcp","label":"DeepWiki","headers":{"Authorization":"Bearer {{gateway_token}}"}}]'
```
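
To preview what a template resolves to, here is a minimal sketch that replaces
`{{key}}` with the key's value. `interpolate` and
the gateway URL are hypothetical; the add-in does the real substitution.

```bash
# Hypothetical preview.
interpolate() {
  local text=$1 pair placeholder value
  shift
  for pair in "$@"; do
    placeholder="{{${pair%%=*}}}"
    value=${pair#*=}
    text=${text//"$placeholder"/"$value"}
  done
  printf '%s\n' "$text"
}

# Hypothetical gateway URL.
interpolate '{{gateway_url}}/deepwiki/mcp' gateway_url=https://llm-gateway.your-org.example
# https://llm-gateway.your-org.example/deepwiki/mcp
```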

## Telemetry

`otlp_endpoint` routes the add-in's OpenTelemetry traces to a collector you
operate. Set it to the collector's base HTTPS URL — the add-in appends
`/v1/traces` and posts OTLP/HTTP. gRPC isn't supported (the add-in runs in a
browser WebView). Leave it unset and no custom collector is configured.

`otlp_headers` supplies authentication headers for that collector, in the same
`key1=value1,key2=value2` format as the standard
`OTEL_EXPORTER_OTLP_HEADERS` variable. URL-encode the value in the manifest.

`otlp_resource_attributes` adds attributes to the OpenTelemetry Resource on
every span, in the same `key1=value1,key2=value2` format as the standard
`OTEL_RESOURCE_ATTRIBUTES` variable. Use this when your collector requires
specific resource attributes for routing or attribution (e.g.
`team.name=platform,deployment.environment=prod`). The add-in already sets
`service.name`, `service.version`, and `git.sha`; values you provide here are
merged on top.
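
A minimal sketch of what the URL-encoded form of an `otlp_headers` value looks
like, assuming ASCII input. `urlencode` and the header values are hypothetical.

```bash
# Hypothetical percent-encoder. Assumption: ASCII input only.
urlencode() {
  local LC_ALL=C s=$1 out= c i
  for (( i = 0; i < ${#s}; i++ )); do
    c=${s:i:1}
    case "$c" in
      [A-Za-z0-9._~-]) out+=$c ;;                 # unreserved: keep as-is
      *) printf -v c '%%%02X' "'$c"; out+=$c ;;   # everything else: %XX
    esac
  done
  printf '%s\n' "$out"
}

# Hypothetical header list.
urlencode 'Authorization=Bearer abc,x-tenant=prod'
# Authorization%3DBearer%20abc%2Cx-tenant%3Dprod
```

Compare the result against the generated XML: a `%2520` where you expected
`%20` means the value was encoded twice.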

Setting these here applies one collector org-wide; per-user routing belongs in
[bootstrap](bootstrap.md#telemetry) — Anthropic's Entra app doesn't carry the
`otlp_*` keys as extension attrs (see [update-user-attrs](update-user-attrs.md)).

## Inference headers

`inference_headers` is a JSON object of extra HTTP headers the add-in attaches
to every request it sends to your gateway (`gateway_url`). Use it for
accounting or cost-allocation tags your gateway expects — e.g., an internal
application ID — so you don't need a header-injecting proxy in front of it.
Applies only when using a gateway; direct cloud connections ignore it.

```bash
inference_headers='{"x-application-id":"app123"}'
```

The add-in treats the values as opaque. `Authorization`, `x-api-key`,
`Content-Type`, `Host`, `Content-Length`, `User-Agent`, `Cookie`, and any
`anthropic-*` / `x-amz-*` / `x-goog-*` header are reserved and silently dropped
because they carry the add-in's own auth and protocol negotiation.
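
Since reserved names are dropped without an error, it can help to screen header
names first. A minimal sketch; `is_reserved_header` is hypothetical.

```bash
# Hypothetical check. Lowercases each name before comparing it to the reserved list.
is_reserved_header() {
  case "$(printf '%s' "$1" | tr '[:upper:]' '[:lower:]')" in
    authorization|x-api-key|content-type|host|content-length|user-agent|cookie) return 0 ;;
    anthropic-*|x-amz-*|x-goog-*) return 0 ;;
    *) return 1 ;;
  esac
}

for name in x-application-id User-Agent; do
  if is_reserved_header "$name"; then echo "dropped: $name"; fi
done
# dropped: User-Agent
```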

Setting it here applies one header set org-wide; per-user values belong in
[bootstrap](bootstrap.md#inference_headers).

## Auto-connect

Default: when all fields for a provider are set, users skip the connection form
and land straight in chat. Ask: should they instead see the form first
(prefilled, one click)? Yes → `auto_connect=0`.

## Allow Claude.ai sign-in

When any enterprise config key is present, users land on the enterprise
connection screen and the **Back** button to Claude.ai sign-in is hidden
(`allow_1p=0`, the default). Set `allow_1p=1` to keep the **Back** button.

## Disabled features

`disabled_features` is a comma-separated list of feature slugs the admin wants
locked for users. Most slugs use `<domain>.<action>` form; `thumbs` and
`web_search` have no action segment. Currently enforced:

| Slug | Effect |
|---|---|
| `skills.authoring` | Blocks creating, editing, and uploading skills (create/update tools, `/skillify`, `.skill` upload + drag-drop, skill editing UI). Running admin-provisioned skills is unaffected. |
| `thumbs` | Blocks response feedback (thumbs up / down and the follow-up prompt). |
| `addin.access` | Kill switch: the add-in refuses to run. Listed here it applies to everyone, so it almost always needs scoping to a document `resource`; use [access-policies](access-policies.md) for that. |
| `file.upload` | Blocks attaching files to the conversation. Usually scoped by `resource` through [access-policies](access-policies.md). |
| `web_search` | Removes the native web_search and web_fetch server tools (queries otherwise egress to Anthropic's third-party search provider) and the user-facing web-search toggle. Code execution is unaffected. Pair with [`mcp_servers`](#mcp-servers) to substitute your own in-network search tool — with native search disabled, the model uses the tool you attach. |
| `permission_mode.accept_all_edits` | Keeps users in the "Ask before edits" permission mode: "Accept all edits" and "Skip all permissions" can't be turned on, and users already in either are moved back. "Always allow" choices for connectors (MCP servers) are unaffected. |
| `permission_mode.dangerously_always_allow` | Removes the "Dangerously always allow" button from approval cards, so users can't switch to "Skip all permissions". Users already in that mode are moved to "Accept all edits", or to "Ask before edits" if `permission_mode.accept_all_edits` is also listed. |

```bash
disabled_features='skills.authoring'
```

Unknown slugs are ignored (forward-compatible). Setting it here applies one
policy org-wide; per-user policy belongs in [bootstrap](bootstrap.md#disabled_features)
(JSON array) — Anthropic's Entra app doesn't carry `disabled_features` as an
extension attr (see [update-user-attrs](update-user-attrs.md)).
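
Because unknown slugs are ignored, a typo leaves the feature enabled with no
error. A minimal sketch that flags anything outside the slug table;
`unknown_slugs` is hypothetical and its list needs updating as slugs are added.

```bash
# Hypothetical typo check: print each slug that isn't currently enforced.
unknown_slugs() {
  printf '%s\n' "$1" | tr ',' '\n' | while IFS= read -r slug; do
    case "$slug" in
      ''|skills.authoring|thumbs|addin.access|file.upload|web_search) ;;
      permission_mode.accept_all_edits|permission_mode.dangerously_always_allow) ;;
      *) printf '%s\n' "$slug" ;;
    esac
  done
}

unknown_slugs 'skills.authoring,websearch,thumbs'
# websearch
```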

## available_models

`available_models` **overrides** the model picker — when set, users see exactly
the models listed, in the listed order, and nothing else. It replaces the
retired `disabled_models` / `additional_models` pair: because it is an
override, it must include every backend model users should keep, not just
additions or removals.

Two formats:

```bash
# comma-separated ids
available_models='claude-opus-4-8,claude-sonnet-5'

# JSON, when picker labels matter — an array of ids and/or {id, label} objects
available_models='[{"id":"claude-opus-4-8","label":"Opus 4.8"},"claude-sonnet-5"]'
```

Unset (or empty) means the picker is unchanged. Setting it here applies
org-wide; per-user policy belongs in [bootstrap](bootstrap.md#available_models).
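
When migrating from the retired pair, the full list has to be rebuilt. A
minimal sketch, assuming the old keys meant "remove these" and "add these"
relative to the picker's current models; `merge_models` and `model-old` are
hypothetical.

```bash
# Hypothetical migration helper. Args are comma-separated id lists.
# Assumption: result = (current + additional) minus disabled, order preserved.
merge_models() {
  local current=$1 disabled=$2 additional=$3 id out=
  local IFS=,
  for id in $current $additional; do
    case ",$disabled," in *",$id,"*) continue ;; esac   # skip disabled ids
    case ",$out," in *",$id,"*) continue ;; esac        # skip duplicates
    out=${out:+$out,}$id
  done
  printf '%s\n' "$out"
}

# 'model-old' is a hypothetical id.
merge_models 'claude-opus-4-8,model-old' 'model-old' 'claude-sonnet-5'
# claude-opus-4-8,claude-sonnet-5
```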

## access_policies

`access_policies` is the IAM-shaped successor to `disabled_features` — a JSON
array of allow/deny statements that gates add-in features:

- **No `resource`** — the statement applies everywhere, exactly like a
  `disabled_features` entry (off for everyone).
- **With a `resource`** — the rule is scoped to matching documents, identified
  by Purview sensitivity label or, for the open document, by file path (block
  the add-in entirely on top-secret documents or on a restricted network share,
  or refuse attaching restricted Office/PDF files).

It covers everything `disabled_features` does, plus conditions, allowlists, and
per-statement attribution. Building one usually means fetching label GUIDs
from Purview, so use the guided command:
[access-policies](access-policies.md). Then pass the result as one more key:

```bash
access_policies='[{"effect":"deny","action":"addin.access","resource":{"type":"open_file","identifiers":[{"type":"mip_label_guid","equals":"<guid>"}]}}]'
```
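
For comparison, a sketch of the resource-less form, assuming `action` takes the
same slugs as `disabled_features`. With no `resource`, it should behave like
`disabled_features='thumbs'`:

```bash
# Assumption: action accepts disabled_features slugs. No resource = off for everyone.
access_policies='[{"effect":"deny","action":"thumbs"}]'
```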

This belongs in the manifest or bootstrap — it is not one of the eight keys
Anthropic's Entra app carries as extension attrs, and more than one statement
soon outgrows an attr's 256-char cap anyway (see
[update-user-attrs](update-user-attrs.md)).

## Version

M365 Admin Center caches by `<Id>` + `<Version>` — re-upload with the same
version is silently ignored. After the script writes `manifest.xml`, ask whether
this replaces an existing deployment; if yes, edit `<Version>` to bump the
fourth segment past their last deployed value. First deploy can leave the
template's version as-is.
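
A minimal sketch of the bump, assuming `<Version>` and its value sit on one
line. `bump_version` is a hypothetical helper that takes the last deployed
version rather than the one in the freshly generated file.

```bash
# Hypothetical helper. Args: manifest path, last deployed version (a.b.c.d).
# Assumption: <Version>...</Version> is on a single line.
bump_version() {
  local file=$1 last=$2 next
  # Increment the fourth segment; 10# forces base 10 for values like 09.
  next="${last%.*}.$(( 10#${last##*.} + 1 ))"
  # Edit in place and keep the original as <file>.bak.
  sed -i.bak "s|<Version>[^<]*</Version>|<Version>$next</Version>|" "$file" &&
    printf '%s\n' "$next"
}
```

`bump_version manifest.xml 1.0.0.9` writes and prints `1.0.0.10`.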

## Run

```bash
node "${CLAUDE_PLUGIN_ROOT}/scripts/build-manifest.mjs" office manifest.xml \
  gcp_project_id=<value> \
  gcp_region=<value> \
  auto_connect=0 \
  ...

# and if they're also deploying Outlook:
node "${CLAUDE_PLUGIN_ROOT}/scripts/build-manifest.mjs" outlook manifest-outlook.xml \
  <same provider keys as above> \
  graph_client_id=<value>   # only if NOT using Anthropic's app via the consent URL
```

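The script fails hard on unknown key names, an unrecognized `graph_cloud`, and
missing required pairings (such as `entra_scope` without `graph_client_id`).
For other values it only checks the shape and warns without blocking, since
their infra may look different.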
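
When both hosts take the same keys, a small wrapper keeps the two files from
drifting apart (for example on `graph_cloud`). A minimal sketch, assuming one
key set suits both hosts; `build_both` is a hypothetical name.

```bash
# Hypothetical wrapper: pass one set of key=value args to both hosts.
# Assumption: every key applies to both the office and outlook manifests.
build_both() {
  local script="${CLAUDE_PLUGIN_ROOT}/scripts/build-manifest.mjs"
  # "$@" keeps JSON values with spaces intact; && skips Outlook if office fails.
  node "$script" office manifest.xml "$@" &&
    node "$script" outlook manifest-outlook.xml "$@"
}
```

Call it with the provider keys, e.g.
`build_both gcp_project_id=<value> gcp_region=<value> auto_connect=0`.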

## Validate

```bash
npx --yes office-addin-manifest validate manifest.xml
npx --yes office-addin-manifest validate manifest-outlook.xml   # if you generated it
```

If validation passes but M365 Admin Center still rejects or ignores the upload,
match the symptom below. Edit `manifest.xml` directly, then re-validate.

| Symptom | Fix |
|---|---|
| "An add-in with this ID already exists" | Replace the text inside `<Id>` with a fresh UUID. The template carries the marketplace install's ID. |
| Re-upload accepted but nothing changes | M365 caches by ID + version. Edit `<Version>` to a higher fourth segment (e.g. `1.0.0.9` → `1.0.0.10`) and re-validate. |
| Don't want PowerPoint (or Word) | Remove the `<Host>` elements for `Presentation` (Word's are `Document`). **Two parallel lists:** the top-level `<Hosts>` uses `Name="Presentation"` and the one under `<VersionOverrides>` uses `xsi:type="Presentation"`. Both must go or the manifest is inconsistent. The `xsi:type` block is multi-line, so delete the whole `<Host xsi:type="Presentation">...</Host>`. |
| Don't want Outlook | Nothing to remove: Outlook is a separate file. Just don't generate it. |
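
A minimal sketch for dropping a host from both lists at once. It assumes the
top-level `<Host Name="...">` is a one-line element and that the `xsi:type`
block opens and closes on separate lines; `remove_host` is hypothetical, so
check the template's layout first and re-validate afterwards.

```bash
# Hypothetical helper. Args: manifest path, host name (e.g. Presentation).
# Assumption: line-oriented layout as described in the lead-in.
remove_host() {
  local file=$1 host=$2
  # First expression: the one-line entry in the top-level <Hosts>.
  # Second expression: the multi-line block under <VersionOverrides>.
  sed -i.bak \
    -e "/<Host Name=\"$host\"/d" \
    -e "/<Host xsi:type=\"$host\">/,/<\/Host>/d" \
    "$file"
}
```

`remove_host manifest.xml Presentation` edits in place and leaves the original
as `manifest.xml.bak`.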
