---
description: Setup wizard — provision Vertex/Bedrock/Foundry/gateway, admin consent, generate manifest(s)
---

# Claude in Office — Direct Cloud Setup

You are walking an enterprise admin through configuring the Claude Office add-in
to call their own cloud instead of Anthropic's API. The output is a customized
`manifest.xml` (plus `manifest-outlook.xml` if they deploy Outlook) that they
deploy via M365 Admin Center.

**Before anything else:** the setup log lives at
`~/Desktop/claude-for-msft-365-install-setup.md` (resolve `~` for their platform). If it
exists, read it first — you may be resuming a prior run and can skip completed
steps. Start a new `## Run — <timestamp>` section and append each command and
its captured output (IDs, URLs) as you go.
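
A minimal sketch of that logging habit on macOS/Linux. The helper names
(`start_run`, `log_cmd`), the `SETUP_LOG` variable, and the UTC timestamp format
are assumptions for illustration; only the path and the heading come from above.

```bash
# Assumption: SETUP_LOG is a hypothetical override; the default is the path above.
SETUP_LOG="${SETUP_LOG:-$HOME/Desktop/claude-for-msft-365-install-setup.md}"

# Hypothetical helper: open a new run section. The octal bytes are the UTF-8
# dash used in the run heading.
start_run() {
  mkdir -p "$(dirname "$SETUP_LOG")"
  printf '\n## Run \342\200\224 %s\n' "$(date -u +%Y-%m-%dT%H:%M:%SZ)" >> "$SETUP_LOG"
}

# Hypothetical helper: run a command, append it and its output to the log as an
# indented code block, echo the output, and return the command's exit status.
log_cmd() {
  out=$("$@" 2>&1) && rc=0 || rc=$?
  printf '\n    $ %s\n' "$*" >> "$SETUP_LOG"
  printf '%s\n' "$out" | sed 's/^/    /' >> "$SETUP_LOG"
  printf '%s\n' "$out"
  return "$rc"
}
```

Usage would be `start_run`, then e.g. `log_cmd node --version`. The wrapper
writes arguments and output verbatim, so keep commands that carry tokens or
client secrets out of it.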

**Check for Node.js** — Steps 4 and 6 shell out to `node` and `npx`. Run
`node --version`. If it's missing, **ask before installing** — it's their
machine. If they say yes, `brew install node` (mac) / `winget install OpenJS.NodeJS`
(win) / whatever their package manager is. If no, stop here.
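
One way to check both tools without installing anything, as a sketch for a
POSIX shell (`have_tools` is a hypothetical helper):

```bash
# Hypothetical helper: report which tools are missing from PATH; never installs.
have_tools() {
  missing=""
  for t in "$@"; do
    command -v "$t" >/dev/null 2>&1 || missing="$missing $t"
  done
  if [ -n "$missing" ]; then
    echo "missing:$missing"
    return 1
  fi
  echo "ok"
}

have_tools node npx || echo "Ask the admin before installing."
```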

**When capturing values from the admin** (IDs, URLs, secrets pasted back from a
console) — don't use AskUserQuestion. That's a choice picker; they're holding a
string. Just say "paste the Client ID when you have it" and read it from their
next message. Use AskUserQuestion only for the actual branch points (gateway vs
vertex, per-user vs org-wide).

## Step 1 — How does the add-in reach Claude?

Ask this first, because it's the thing admins get wrong: **do you already run
an LLM gateway (LiteLLM, Portkey, Kong, etc.)?**

- **Yes → `gateway`.** This holds even if the gateway routes to Vertex or
  Bedrock under the hood: the add-in talks to *your gateway*, not to Google or
  AWS. You just need the gateway URL and token.
- **No → `vertex`, `bedrock`, or `foundry`.** The add-in authenticates directly
  to the cloud provider. Pick where your infra lives.

| Path | What it means | Provisioning | Manifest keys |
|---|---|---|---|
| `gateway` | Add-in → your gateway → (whatever) | None | `gateway_url`, `gateway_token` (+ `gateway_api_format` if not `/v1/messages`) |
| `vertex` | Add-in → Google Vertex AI, directly | Google OAuth client | `gcp_project_id`, `gcp_region`, `google_client_id`, `google_client_secret` |
| `bedrock` | Add-in → AWS Bedrock, directly | IAM OIDC provider + role | `aws_role_arn`, `aws_region`, `entra_sso=1` |
| `foundry` | Add-in → Azure AI Foundry, directly | Foundry resource + API key | `azure_resource_name`, `azure_api_key` |
| `foundry` (keyless) | Add-in → Azure AI Foundry, per-user Entra sign-in | Foundry resource + your Entra app | `azure_resource_name`, `entra_sso=1`, `graph_client_id`, `entra_scope=https://cognitiveservices.azure.com/.default`, `gateway_auth_source=entra` |

Bedrock, keyless Foundry, and per-user config (bootstrap endpoint or extension
attrs) need `entra_sso=1`: the add-in acquires the user's Entra token to
authenticate those flows. See the Entra SSO section in [manifest](manifest.md).
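
The table can double as a checklist. This is a minimal sketch that lists which
keys are still uncaptured for a path; the helper names and the
`foundry-keyless` label are assumptions, and the key lists are taken from the
table and the provider sections.

```bash
# Hypothetical helper: keys each path needs ("foundry-keyless" is an assumed label).
required_keys() {
  case "$1" in
    gateway) echo "gateway_url gateway_token" ;;
    vertex)  echo "gcp_project_id gcp_region google_client_id google_client_secret" ;;
    bedrock) echo "aws_role_arn aws_region entra_sso" ;;
    foundry) echo "azure_resource_name azure_api_key" ;;
    foundry-keyless)
      echo "azure_resource_name entra_sso graph_client_id entra_scope gateway_auth_source" ;;
  esac
}

# Hypothetical helper: print each required key absent from the key=value args.
missing_keys() {
  route=$1; shift
  for key in $(required_keys "$route"); do
    found=no
    for kv in "$@"; do
      if [ "${kv%%=*}" = "$key" ]; then found=yes; fi
    done
    if [ "$found" = no ]; then echo "$key"; fi
  done
}

missing_keys bedrock aws_region=us-east-1 entra_sso=1   # prints: aws_role_arn
```

Run it against everything captured, before the Step 3 split moves some keys out
of the manifest.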

## Step 1b — Which Office apps?

Ask: **Excel/Word/PowerPoint, Outlook, or both?** Outlook is a separate
manifest and has extra prerequisites.

If they're deploying Outlook:
- **Outlook needs a newer model.** On a third-party platform, Claude for
  Outlook supports only Claude Opus 4.7 and later and Claude Sonnet 5 and
  later. Confirm one of those in Step 6: with only older models enabled, the
  add-in connects and then fails on every message.
- **Microsoft Graph admin consent is required.** Run
  [consent](consent.md#outlook--microsoft-graph-consent) — a Global Admin opens
  one URL and clicks Accept. Do this before generating the manifest so you can
  ask whether they're using Anthropic's app (no `graph_client_id` needed) or
  their own Entra app (capture `graph_client_id`).
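
The Outlook model floor can be checked against a model ID. This is a rough
sketch, assuming IDs follow the `claude-<family>-<major>[-<minor>]` shape seen
in Step 6; `outlook_ok` is a hypothetical helper, not something the add-in ships.

```bash
# Hypothetical helper: "yes" for Opus >= 4.7 or Sonnet >= 5, otherwise "no".
# Assumption: IDs look like [prefix.]claude-<family>-<major>[-<minor>][suffix].
outlook_ok() {
  case "$1" in
    *claude-opus-*)   family=opus;   min=407 ;;
    *claude-sonnet-*) family=sonnet; min=500 ;;
    *) echo no; return 0 ;;
  esac
  ver=${1##*claude-$family-}
  major=$(printf '%s\n' "$ver" | sed -nE 's/^([0-9]+).*/\1/p')
  # A minor version has 1-2 digits, so an 8-digit date suffix is not mistaken for one.
  minor=$(printf '%s\n' "$ver" | sed -nE 's/^[0-9]+-([0-9]{1,2})([^0-9].*)?$/\1/p')
  if [ $(( ${major:-0} * 100 + ${minor:-0} )) -ge "$min" ]; then echo yes; else echo no; fi
}

outlook_ok us.anthropic.claude-opus-4-7    # prints: yes
outlook_ok claude-sonnet-4-5@20250929      # prints: no
```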

Branch to the matching section below.

---

## Vertex AI

### 1a. Prerequisites

Confirm with the admin:
- GCP project ID (they should know this)
- Region with Claude model quota (typically `us-east5`)

### 1b. Create the OAuth client

No `gcloud` command exists for this. Open the console link (substitute their
project ID), walk them through it, and have them paste back the client ID and
secret.

> Open: `https://console.cloud.google.com/apis/credentials?project=<PROJECT_ID>`
> → **Create Credentials** → **OAuth client ID**
> - Application type: **Web application**
> - Name: `Claude for Office`
> - Authorized redirect URI: `https://pivot.claude.ai/auth/callback`
> → **Create** → copy the **Client ID** and **Client Secret**

Enable the Vertex API while they're there:

```bash
gcloud services enable aiplatform.googleapis.com --project=<PROJECT_ID>
```

Capture: `gcp_project_id`, `gcp_region`, `google_client_id`, `google_client_secret`.

Continue to [Step 3](#step-3--decide-whats-org-wide-vs-per-user). Vertex uses
Google OAuth, not Entra, so admin consent isn't needed unless you also opt into
per-user config (in which case come back to Step 2 after deciding in Step 3).

---

## Bedrock

### 1a. Prerequisites

Confirm with the admin:
- AWS account ID and a region with Claude model access (usually `us-east-1`)
- Their Azure tenant ID (from Entra admin center, or `az account show --query tenantId -o tsv`)
- `aws` CLI configured against the target account

### 1b. Create OIDC provider + role

Three `aws iam` calls. The trust policy's `aud` condition is the security
boundary — only tokens Azure minted for the Claude add-in can assume this role.

If a manifest will carry their own Entra app (`graph_client_id`, captured in
Step 1b, "Which Office apps?"), the add-in signs in as that app. The ID token's
`aud` is then that app's client ID, and AWS rejects the token unless that ID is
listed:
- Every manifest uses their app: set `CLAUDE_APP_ID` below to their app's ID.
- One manifest uses their app and the other Anthropic's: list both IDs, with
  `--client-id-list "<id1>" "<id2>"` and `["<id1>", "<id2>"]` as the value of
  the trust policy's `aud` condition.
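
For the two-app case, a minimal sketch that emits the trust policy for any
number of client IDs. `trust_policy` is a hypothetical helper and the sample
values are placeholders; the policy shape mirrors the single-ID script in this
section.

```bash
# Hypothetical helper: trust_policy <account> <tenant-id> <client-id>...
trust_policy() {
  account=$1; tenant=$2; shift 2
  issuer="login.microsoftonline.com/${tenant}/v2.0"
  auds=$(printf '"%s", ' "$@")   # quote each ID and join with ", "
  auds=${auds%, }                # drop the trailing separator
  cat <<EOF
{
  "Version": "2012-10-17",
  "Statement": [{
    "Effect": "Allow",
    "Principal": {"Federated": "arn:aws:iam::${account}:oidc-provider/${issuer}"},
    "Action": "sts:AssumeRoleWithWebIdentity",
    "Condition": {"StringEquals": {"${issuer}:aud": [${auds}]}}
  }]
}
EOF
}

# Placeholder account, tenant, and app ID, plus Anthropic's app ID.
trust_policy 111122223333 tenant-guid their-app-id c2995f31-11e7-4882-b7a7-ef9def0a0266
```

IAM treats multiple values for one `StringEquals` key as OR, so a token from
either app can assume the role. Pass the result as
`--assume-role-policy-document "$(trust_policy …)"`.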

Substitute their tenant ID and region:

```bash
TENANT_ID="<their-azure-tenant-guid>"
CLAUDE_APP_ID="c2995f31-11e7-4882-b7a7-ef9def0a0266"
AWS_REGION="us-east-1"
ACCOUNT=$(aws sts get-caller-identity --query Account --output text)
ISSUER="login.microsoftonline.com/${TENANT_ID}/v2.0"

# OIDC identity provider. Thumbprint is required by the API; AWS validates
# major IdPs via its own trust store, but the param can't be omitted.
THUMBPRINT=$(openssl s_client -servername login.microsoftonline.com \
  -connect login.microsoftonline.com:443 </dev/null 2>/dev/null \
  | openssl x509 -fingerprint -sha1 -noout | cut -d= -f2 | tr -d ':')

aws iam create-open-id-connect-provider \
  --url "https://${ISSUER}" \
  --client-id-list "${CLAUDE_APP_ID}" \
  --thumbprint-list "${THUMBPRINT}"

PROVIDER_ARN="arn:aws:iam::${ACCOUNT}:oidc-provider/${ISSUER}"

# Role with trust policy gated on aud.
aws iam create-role --role-name ClaudeBedrockAccess \
  --assume-role-policy-document '{
    "Version": "2012-10-17",
    "Statement": [{
      "Effect": "Allow",
      "Principal": {"Federated": "'"${PROVIDER_ARN}"'"},
      "Action": "sts:AssumeRoleWithWebIdentity",
      "Condition": {
        "StringEquals": {"'"${ISSUER}"':aud": "'"${CLAUDE_APP_ID}"'"}
      }
    }]
  }'

# Bedrock invoke permissions.
aws iam put-role-policy --role-name ClaudeBedrockAccess \
  --policy-name BedrockInvoke \
  --policy-document '{
    "Version": "2012-10-17",
    "Statement": [{
      "Effect": "Allow",
      "Action": ["bedrock:InvokeModel", "bedrock:InvokeModelWithResponseStream"],
      "Resource": [
        "arn:aws:bedrock:*::foundation-model/anthropic.*",
        "arn:aws:bedrock:*:'"${ACCOUNT}"':inference-profile/us.anthropic.*"
      ]
    }]
  }'

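# Values to capture (IAM is global, so AWS_REGION is only needed here).
echo "aws_role_arn: arn:aws:iam::${ACCOUNT}:role/ClaudeBedrockAccess"
echo "aws_region: ${AWS_REGION}"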
```

If `create-open-id-connect-provider` errors with `EntityAlreadyExists`, a
provider for that issuer already exists. That's fine: the ARN is deterministic
(`arn:aws:iam::<account>:oidc-provider/<issuer>`), so the role will trust it.
Two follow-ups:
- Add any client ID the provider lacks with
  `aws iam add-client-id-to-open-id-connect-provider`.
- If the role exists too, make sure its trust policy's `aud` condition lists
  the ID. `aws iam update-assume-role-policy` replaces the whole trust policy,
  so start from the current one:
  `aws iam get-role --role-name ClaudeBedrockAccess --query Role.AssumeRolePolicyDocument`.
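
A sketch of that recovery path, assuming the `aws` CLI is configured for the
target account. The three wrapper names and the `trust.json` file are
hypothetical; the `aud` edit itself is left manual so no existing statement is
lost.

```bash
# Hypothetical helper: register one or more client IDs on the existing provider.
add_client_ids() {
  arn=$1; shift
  for id in "$@"; do
    aws iam add-client-id-to-open-id-connect-provider \
      --open-id-connect-provider-arn "$arn" --client-id "$id" || return 1
  done
}

# Hypothetical helper: save the role's current trust policy to a file.
save_trust_policy() {
  aws iam get-role --role-name ClaudeBedrockAccess \
    --query Role.AssumeRolePolicyDocument --output json > "$1"
}

# Hypothetical helper: replace the whole trust policy with the edited file.
apply_trust_policy() {
  aws iam update-assume-role-policy --role-name ClaudeBedrockAccess \
    --policy-document "file://$1"
}
```

Order: `add_client_ids "$PROVIDER_ARN" "$CLAUDE_APP_ID"`, then
`save_trust_policy trust.json`, add the ID to the `aud` value, and
`apply_trust_policy trust.json`.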

Capture: `aws_role_arn`, `aws_region`. Add `entra_sso=1` when generating the
manifest — Bedrock needs the Entra ID token as the STS web identity.

Continue to [Step 2](#step-2--azure-admin-consent).

---

## Gateway

No provisioning. Ask for the gateway base URL (LiteLLM, Portkey, etc.) and the
token. If the token varies per user, it goes in [Step 5](#step-5--per-user-config)
instead of the manifest.

Capture: `gateway_url`, `gateway_token`.

**API format.** Ask: does the gateway expose the Anthropic `/v1/messages` API,
or is it a pass-through to Bedrock (`/model/{id}/invoke…`) or Vertex
(`…:rawPredict`)? Almost always Anthropic — LiteLLM/Portkey/Kong default to
it, and a unified `/v1/messages` route is the point of running a gateway. Only
set `gateway_api_format` to `bedrock` or `vertex` if the gateway is a thin
proxy that preserves the upstream wire format. If `vertex`, also capture
`gcp_project_id` (their GCP project) and `gcp_region` (typically `us-east5`) —
they're path segments in the URL the add-in constructs. Point `gateway_url` at
the pass-through path, e.g. `https://litellm.acme.com/bedrock` or
`…/vertex_ai/v1`.
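
To see why the project and region matter only for `vertex`, here is a minimal
sketch of the request URL per format. It assumes the add-in builds the same
paths as the Step 6 curls; `gateway_endpoint` is a hypothetical helper.

```bash
# Hypothetical helper: gateway_endpoint <format> <gateway_url> <model> [project] [region]
# Assumption: paths match the Step 6 smoke-test URLs.
gateway_endpoint() {
  base=${2%/}   # tolerate a trailing slash
  case "$1" in
    anthropic) echo "$base/v1/messages" ;;      # model travels in the body
    bedrock)   echo "$base/model/$3/invoke" ;;  # model travels in the path
    vertex)    echo "$base/projects/$4/locations/$5/publishers/anthropic/models/$3:rawPredict" ;;
    *) echo "unknown format: $1" >&2; return 1 ;;
  esac
}

gateway_endpoint bedrock https://litellm.acme.com/bedrock us.anthropic.claude-opus-4-7
# prints: https://litellm.acme.com/bedrock/model/us.anthropic.claude-opus-4-7/invoke
```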

**Auth header scheme.** The add-in sends the token as `x-api-key: <token>` by
default, which LiteLLM, Portkey, and Kong accept out of the box. If their
gateway expects `Authorization: Bearer <token>` instead (common for
custom/enterprise gateways), set `gateway_auth_header=authorization`. If
they're unsure, run the Step 6 smoke test with `x-api-key` first: a 401 with
"no Authorization header" in the gateway logs means they need `authorization`.
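
A small sketch of how the setting maps to the header, handy for building the
smoke-test curl (`auth_header` is a hypothetical helper; an empty setting stands
in for an unset key):

```bash
# Hypothetical helper: auth_header <gateway_auth_header value> <token>
auth_header() {
  case "${1:-x-api-key}" in           # unset falls back to the default scheme
    x-api-key)     echo "x-api-key: $2" ;;
    authorization) echo "Authorization: Bearer $2" ;;
    *) echo "unknown gateway_auth_header: $1" >&2; return 1 ;;
  esac
}

auth_header "" demo-token              # prints: x-api-key: demo-token
auth_header authorization demo-token   # prints: Authorization: Bearer demo-token
```

In a curl, that becomes `-H "$(auth_header authorization "<token>")"`.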

Continue to [Step 3](#step-3--decide-whats-org-wide-vs-per-user). Gateway auth
is token-based, not Entra, so admin consent isn't needed unless you also opt
into per-user config (in which case come back to Step 2 after deciding in Step 3).

---

## Azure AI Foundry

### 1a. Prerequisites

Confirm with the admin:
- An Azure AI Foundry resource with at least one Claude model deployed
- The resource name (the subdomain of the endpoint URL — e.g. `contoso-foundry`
  from `https://contoso-foundry.services.ai.azure.com`)
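
If they paste the full endpoint instead, a quick sketch to pull out the name
(`foundry_resource_name` is a hypothetical helper; it assumes the name is the
first label of the host):

```bash
# Hypothetical helper: strip the scheme, then keep everything before the first dot.
foundry_resource_name() {
  host=${1#*://}
  echo "${host%%.*}"
}

foundry_resource_name https://contoso-foundry.services.ai.azure.com   # prints: contoso-foundry
```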

### 1b. Get the API key

Open the resource in the Azure Portal, then **Keys and Endpoint** → copy
**KEY 1**. The add-in auto-detects which Claude models are deployed in the
resource, so no model config is needed here.

Capture: `azure_resource_name`, `azure_api_key`.

### 1c. Keyless alternative: per-user Entra sign-in

To avoid distributing the resource key, skip it and have each user authenticate
with their own Entra identity. Instead of the API key, capture
`azure_resource_name`, `entra_sso=1`, `graph_client_id` (your own Entra app),
`entra_scope=https://cognitiveservices.azure.com/.default`, and
`gateway_auth_source=entra`. This needs the Entra app configured with the Azure
Cognitive Services `user_impersonation` permission and each user granted the
**Cognitive Services User** role on the resource — see [entra-app](entra-app.md).
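
The role grant can be sketched with the `az` CLI. This assumes the admin is
signed in with rights to assign roles, knows the resource group, and that the
Azure account name matches `azure_resource_name`; `grant_foundry_user` is a
hypothetical helper.

```bash
# Hypothetical helper: grant_foundry_user <account-name> <resource-group> <assignee>...
# Assumption: the account name equals azure_resource_name.
grant_foundry_user() {
  name=$1; group=$2; shift 2
  scope=$(az cognitiveservices account show --name "$name" \
    --resource-group "$group" --query id -o tsv) || return 1
  for who in "$@"; do
    az role assignment create --assignee "$who" \
      --role "Cognitive Services User" --scope "$scope" || return 1
  done
}
```

For example, `grant_foundry_user contoso-foundry <resource-group> <group-object-id>`.
Assigning to an Entra group is usually less upkeep than one call per user.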

Key-based: continue to [Step 3](#step-3--decide-whats-org-wide-vs-per-user).
No admin consent is needed unless you also opt into per-user config (in which
case come back to Step 2 after deciding in Step 3). Keyless: continue to
[Step 2](#step-2--azure-admin-consent), since this path always needs admin
consent on the Cognitive Services permission.

---

## Step 2 — Azure admin consent

**Only required when `entra_sso=1`**: that is, Bedrock (the Entra token is the
STS web identity), keyless Foundry, or per-user config via extension
attrs/bootstrap. If none of these applies, skip to Step 3.

Read `${CLAUDE_PLUGIN_ROOT}/commands/consent.md` and follow it.

## Step 3 — Decide what's org-wide vs. per-user

The add-in reads per-user extension attributes first, then falls back to
manifest params. On Anthropic's Entra app (the default, when `graph_client_id`
is unset), extension attrs carry only the eight connection keys: gateway URL and
token, Bedrock role and region, GCP project and region, and Google OAuth client
ID and secret (see `update-user-attrs.md`). Anything else that varies per user
needs a bootstrap endpoint. So the question is: **of the values captured in
Step 1, do any vary per user?**

Ask concretely — don't make them map it themselves:
- Gateway: is it one URL for everyone? One token, or a token per user?
- Vertex: same project for everyone? Same region, or do some users need a
  different one for data residency?
- Bedrock: same role for everyone, or team-specific roles?

| Answer | Split |
|---|---|
| Nothing varies | Everything → manifest. Skip Step 5. |
| Unique per user (e.g. gateway token) | Unique key → Step 5, rest → manifest. |

Write the split into the setup log so Step 4 and Step 5 each know their subset.
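
A minimal sketch of producing that split as log-ready lines. `split_keys` and
its output format are assumptions; it prints key names only, so no secret value
reaches the log.

```bash
# Hypothetical helper: split_keys "<space-separated per-user keys>" key=value...
split_keys() {
  per_user=" $1 "; shift
  for kv in "$@"; do
    key=${kv%%=*}
    case "$per_user" in
      *" $key "*) echo "- $key -> Step 5" ;;    # admin said it varies per user
      *)          echo "- $key -> manifest" ;;  # same for everyone
    esac
  done
}

# One shared URL, a token per user (placeholder values).
split_keys "gateway_token" gateway_url=https://litellm.acme.com gateway_token=x
# - gateway_url -> manifest
# - gateway_token -> Step 5
```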

## Step 4 — Generate the manifest

Read `${CLAUDE_PLUGIN_ROOT}/commands/manifest.md` and follow it with the
**org-wide** values from Step 3. Generate one file per host from Step 1b:

```bash
node "${CLAUDE_PLUGIN_ROOT}/scripts/build-manifest.mjs" office  manifest.xml         <key>=<value> ...
node "${CLAUDE_PLUGIN_ROOT}/scripts/build-manifest.mjs" outlook manifest-outlook.xml <key>=<value> ...
```

Then validate each file you generated:

```bash
npx -y office-addin-manifest validate manifest.xml
npx -y office-addin-manifest validate manifest-outlook.xml
```
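
The build and validate calls can be chained per host so a failed build never
gets validated. This is a sketch using only the commands above;
`build_manifest` is a hypothetical wrapper.

```bash
# Hypothetical wrapper: build_manifest <office|outlook> key=value...
build_manifest() {
  host=$1; shift
  case "$host" in
    office)  out=manifest.xml ;;
    outlook) out=manifest-outlook.xml ;;
    *) echo "unknown host: $host" >&2; return 2 ;;
  esac
  # Validate only if the build succeeded.
  node "${CLAUDE_PLUGIN_ROOT}/scripts/build-manifest.mjs" "$host" "$out" "$@" &&
    npx -y office-addin-manifest validate "$out"
}
```

For a Bedrock deployment, that would be
`build_manifest office aws_role_arn=<arn> aws_region=us-east-1 entra_sso=1`.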

## Step 5 — Per-user config

Skip unless Step 3 routed something here. Otherwise pick a mechanism by what
you're carrying:

| Carrying | Use | Read |
|---|---|---|
| One of the eight connection keys from Step 3 — token, region, role | Extension attrs | `${CLAUDE_PLUGIN_ROOT}/commands/update-user-attrs.md` |
| `mcp_servers`, `skills`, any other provider, telemetry or policy key, anything structured | Bootstrap endpoint | `${CLAUDE_PLUGIN_ROOT}/commands/bootstrap.md` |

Attrs are an `az rest PATCH` per user — less work, but on Anthropic's app only
those eight keys, and always flat strings ≤256 chars. Bootstrap is an HTTPS
service you build — more work, no shape limits.
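
The choice can be sketched as a function of key and value, assuming Anthropic's
app and that the eight attrs use the same names as the manifest keys
(`pick_mechanism` is a hypothetical helper):

```bash
# Hypothetical helper: pick_mechanism <key> <value>
# Assumption: Anthropic's app, attr names match the manifest key names.
pick_mechanism() {
  value=$2
  case "$1" in
    gateway_url|gateway_token|aws_role_arn|aws_region|gcp_project_id|gcp_region|google_client_id|google_client_secret)
      # Attrs hold flat strings of at most 256 characters.
      if [ "${#value}" -le 256 ]; then echo attrs; else echo bootstrap; fi ;;
    *) echo bootstrap ;;
  esac
}

pick_mechanism gcp_region us-east5   # prints: attrs
pick_mechanism mcp_servers '[]'      # prints: bootstrap
```

Note the length check: a long per-user token may need bootstrap even though its
key is one of the eight.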

## Step 6 — Verify a model is reachable

Before they deploy, confirm at least one of **Claude Sonnet 4.5** or
**Claude Opus 4.5** (or newer) actually answers. A manifest that points at an
unenabled model deploys fine and then fails silently at the first user message.

For Outlook, the model must be **Claude Opus 4.7** or **Claude Sonnet 5** (or
newer), so replace the Sonnet 4.5 ID in the examples below:
- `gateway_api_format=bedrock` curl: `us.anthropic.claude-opus-4-7` or
  `us.anthropic.claude-sonnet-5`, with no `-v1:0` suffix.
- `gateway_api_format=vertex` curl: `claude-opus-4-7` or `claude-sonnet-5`,
  with no `@` date.

**Gateway:** probe with a 1-token request and read the status code:
- 200: it works.
- 404: the gateway doesn't route that model name. Try the other model, or ask
  them to check their gateway config.
- 429: auth works but that model has no quota. Try the other model.
- 401/403: the token or the auth header scheme is wrong, which is a Step 1
  problem.

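Pick the curl that matches `gateway_api_format`. The examples send a Bearer
token, which matches `gateway_auth_header=authorization`; if that key is unset
or `x-api-key` (the default), replace the auth header with
`-H 'x-api-key: <token>'`. On Windows, swap `/dev/null` for `NUL`.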

`gateway_api_format=anthropic` (default):
```bash
curl -s -o /dev/null -w '%{http_code}\n' "<gateway_url>/v1/messages" \
  -H 'content-type: application/json' -H 'authorization: Bearer <token>' \
  -d '{"model":"claude-sonnet-4-5","max_tokens":1,"messages":[{"role":"user","content":"hi"}]}'
```

`gateway_api_format=bedrock` — model goes in the path, **not** the body:
```bash
curl -s -o /dev/null -w '%{http_code}\n' \
  "<gateway_url>/model/us.anthropic.claude-sonnet-4-5-20250929-v1:0/invoke" \
  -H 'content-type: application/json' -H 'authorization: Bearer <token>' \
  -d '{"anthropic_version":"bedrock-2023-05-31","max_tokens":1,"messages":[{"role":"user","content":"hi"}]}'
```

`gateway_api_format=vertex` — model, project, and region all go in the path:
```bash
curl -s -o /dev/null -w '%{http_code}\n' \
  "<gateway_url>/projects/<gcp_project_id>/locations/<gcp_region>/publishers/anthropic/models/claude-sonnet-4-5@20250929:rawPredict" \
  -H 'content-type: application/json' -H 'authorization: Bearer <token>' \
  -d '{"anthropic_version":"vertex-2023-10-16","max_tokens":1,"messages":[{"role":"user","content":"hi"}]}'
```
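
Each curl prints only a status code, so it can be fed to a small interpreter.
This is a sketch of the mapping described for the gateway probe;
`explain_status` and its messages are hypothetical.

```bash
# Hypothetical helper: turn a probe's HTTP status into the next action.
# Returns 0 only for 200, so it can gate the rest of the step.
explain_status() {
  case "$1" in
    200)     echo "ok: log the model name"; return 0 ;;
    404)     echo "model not routed: try the other model or check gateway config" ;;
    429)     echo "auth ok, no quota: try the other model" ;;
    401|403) echo "auth rejected: recheck the Step 1 token and header" ;;
    000)     echo "no HTTP response: check gateway_url and network" ;;  # curl prints 000
    *)       echo "unexpected status $1" ;;
  esac
  return 1
}

explain_status 200   # prints: ok: log the model name
```

Wrap any of the curls as `explain_status "$(curl …)"`.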

**Vertex:** model enablement is console-only; accepting the EULA has no API. Open
the Model Garden page, confirm at least one model (for Outlook, Opus 4.7+ or
Sonnet 5+) shows **Enabled** (not "Request access") for their region:

> `https://console.cloud.google.com/vertex-ai/publishers/anthropic?project=<PROJECT_ID>`

If it says "Request access", they click through, accept the terms, and wait for
the model to be enabled. Make no API call until they confirm.
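
**Foundry:** the same 1-token probe should work against the resource. This is a
minimal sketch, assuming the resource serves the Messages API under
`/anthropic/v1/messages` and that `model` is the deployment name; check both
against the deployment's details page. `foundry_probe` is a hypothetical helper.

```bash
# Hypothetical helper: foundry_probe <azure_resource_name> <deployment> <auth header>
# Assumption: the Messages API lives under /anthropic on the resource endpoint.
foundry_probe() {
  curl -s -o /dev/null -w '%{http_code}\n' \
    "https://$1.services.ai.azure.com/anthropic/v1/messages" \
    -H 'content-type: application/json' -H 'anthropic-version: 2026-10-21' \
    -H "$3" \
    -d '{"model":"'"$2"'","max_tokens":1,"messages":[{"role":"user","content":"hi"}]}'
}
```

Key-based: pass `"x-api-key: <azure_api_key>"` as the third argument. Keyless:
pass `"Authorization: Bearer <token>"` with a token from
`az account get-access-token --resource https://cognitiveservices.azure.com --query accessToken -o tsv`,
which tests the signed-in admin's role rather than an end user's.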

**Bedrock:** AWS no longer has a per-model access page: serverless models are
enabled by default, but two one-time steps remain. Anthropic models need a
use-case form per account (submitting it from an AWS Organization's management
account covers its member accounts), and each model is subscribed through AWS
Marketplace the first time an identity with the `aws-marketplace:Subscribe`,
`ViewSubscriptions` and `Unsubscribe` permissions invokes it in the account.
The `ClaudeBedrockAccess` role has none of these, so users cannot trigger that
subscription; an admin who has them makes the first call. Signed in as that
admin, in the Bedrock console for their region, pick a Claude 4.5+ model (for
Outlook, Opus 4.7+ or Sonnet 5) from the model catalog, submit the use-case
details if the console asks for them, then open the model in the playground and
send a test prompt. AWS finishes the subscription in the background and a first
prompt can answer even if the subscription then fails (for example, if the
account has no valid payment method for AWS Marketplace), so send a second
prompt 15 minutes later and confirm it also gets a reply — once for each model
users should be able to pick:

> `https://console.aws.amazon.com/bedrock/home?region=<aws_region>`
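
Once the use-case form is in, the two-prompt check can also be sketched from the
CLI. This assumes AWS CLI v2 running as that same admin; the helper names, the
output file, and the `WAIT_SECONDS` override are hypothetical.

```bash
# Hypothetical helper: one 1-token call. bedrock_ping <region> <model-id>
bedrock_ping() {
  aws bedrock-runtime invoke-model --region "$1" --model-id "$2" \
    --content-type application/json --cli-binary-format raw-in-base64-out \
    --body '{"anthropic_version":"bedrock-2023-05-31","max_tokens":1,"messages":[{"role":"user","content":"hi"}]}' \
    "${TMPDIR:-/tmp}/bedrock-ping.json" >/dev/null
}

# Hypothetical helper: call, wait 15 minutes (900 s) for the subscription to
# settle, then call again. Only a second success counts as verified.
bedrock_verify() {
  bedrock_ping "$1" "$2" || { echo "first call failed: $2"; return 1; }
  sleep "${WAIT_SECONDS:-900}"
  bedrock_ping "$1" "$2" || { echo "second call failed: $2"; return 1; }
  echo "verified: $2"
}
```

For example,
`bedrock_verify us-east-1 us.anthropic.claude-sonnet-4-5-20250929-v1:0`.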

Log the verified model name to the setup log. Don't proceed until you have a
200, a confirmed "Enabled", or a Bedrock test prompt that still answers 15
minutes after the first — whichever matches their path.

## Step 7 — Deploy

Walk them through the upload. There are a few screens, and the user-assignment
one is a real decision. If Step 4 produced two manifests, do this once per file.

> Open: `https://admin.cloud.microsoft/?#/Settings/IntegratedApps`
> → **Upload custom apps**
> - App type: **Office Add-in**
> - Choose how: **Upload manifest file (.xml) from device** → select `manifest.xml` (or `manifest-outlook.xml`)
> - It validates on upload. If it errors here, Step 4's `npx office-addin-manifest validate` should have caught it — re-run that.

**Users screen** — the decision point:
- If Step 5 was skipped (nothing varies per user) → **Entire organization** is fine.
- If Step 5 wrote per-user attrs → assign to **Specific users/groups** matching
  exactly who got PATCHed. Everyone else would open the add-in with no config.
- First deploy? Start with **Just me** or a pilot group, confirm it works, then
  widen. You can change assignment later without redeploying.

> → **Accept permissions** → **Finish deployment**

Propagation to users takes up to 24 hours (usually much faster). The add-in
appears under **Home → Add-ins** in Excel/Word/PowerPoint once it lands.

Append the final manifest path(s) and the assignment scope to the setup log. Done.
