---
description: Set per-user config (tokens, region overrides) via Azure AD extension attributes
---

# Per-user config via extension attributes

The eight attributes below are already registered on Anthropic's app
(`c2995f31-…`), so you don't create schema; you only write values. Write
`extension_c2995f3111e74882b7a7ef9def0a0266_<key>` on the user with Graph, and
the add-in reads it back as the `extn.<key>` claim in the user's ID token.
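
A minimal sketch of that name mapping, handy when scripting either side. The
helper names `graph_attr` and `token_claim` are hypothetical, not part of any
CLI.

```bash
# Anthropic's app ID without hyphens, as it appears in the Graph property name.
APP_ID_NO_HYPHENS=c2995f3111e74882b7a7ef9def0a0266

# Hypothetical helper: the user property you PATCH through Graph.
graph_attr() { printf 'extension_%s_%s\n' "$APP_ID_NO_HYPHENS" "$1"; }

# Hypothetical helper: the ID-token claim the add-in reads back.
token_claim() { printf 'extn.%s\n' "$1"; }

graph_attr gcp_region    # extension_c2995f3111e74882b7a7ef9def0a0266_gcp_region
token_claim gcp_region   # extn.gcp_region
```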

**Requires `entra_sso=1` in the manifest.** Without it the add-in never
acquires an Entra token, so these attributes are never read and silently do
nothing.

**Only these eight keys work this way on Anthropic's app.** It issues `extn.*`
claims for no other attribute, so a value under any other attribute name never
reaches the add-in. Attributes override manifest params, and a
[bootstrap](bootstrap.md) response overrides both. Each value is limited to 256
characters.

| Key | Per-user use case |
|---|---|
| `gateway_token` | Per-user API key (rotation) |
| `gateway_url` | Route different teams to different gateways |
| `gcp_project_id` | Different teams on different GCP projects |
| `gcp_region` | Data-residency override |
| `google_client_id` `google_client_secret` | Different OAuth client per team (uncommon) |
| `aws_role_arn` `aws_region` | Different Bedrock roles by team |
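
Both rules (eight keys, 256 characters) can be checked locally before any
write. A minimal sketch, assuming Anthropic's app; `check_attr` is a
hypothetical helper name.

```bash
# Hypothetical helper: check_attr <key> <value>
# Returns 0 if the pair can reach the add-in as an extn.<key> claim.
check_attr() {
  case "$1" in
    gateway_token|gateway_url|gcp_project_id|gcp_region) ;;
    google_client_id|google_client_secret|aws_role_arn|aws_region) ;;
    *) echo "unsupported key: $1" >&2; return 1 ;;
  esac
  # Report only the length, never the value, since it may be a secret.
  if [ "${#2}" -gt 256 ]; then
    echo "value for $1 is ${#2} chars (max 256)" >&2
    return 1
  fi
}

check_attr gcp_region europe-west4 && echo ok      # ok
check_attr disabled_features x || echo rejected    # rejected
```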

On Anthropic's app, anything else that varies per user (`azure_api_key`,
`disabled_features`, `available_models`, `inference_headers`,
`gateway_api_format`, the `otlp_*` telemetry keys) goes in a
[bootstrap endpoint](bootstrap.md) response. `bootstrap_url` itself goes in the
manifest, one value for everyone; the endpoint tells users apart by the Entra
token it validates.
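
With three places a value can come from, the override order (bootstrap, then
attribute, then manifest) decides what a user actually gets. A sketch of that
order, not the add-in's code: `effective_value` and the region values are
hypothetical.

```bash
# Hypothetical helper: effective_value <bootstrap> <attribute> <manifest>
# Pass "" for a place that supplies no value; prints the first value supplied.
effective_value() {
  printf '%s\n' "${1:-${2:-$3}}"
}

# Placeholder regions for illustration.
effective_value ""    ""           us-east5   # us-east5 (manifest only)
effective_value ""    europe-west4 us-east5   # europe-west4 (attribute wins)
effective_value asia1 europe-west4 us-east5   # asia1 (bootstrap wins)
```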

**Bring-your-own Entra app (`graph_client_id`):** the token comes from *your*
app, so the `extension_c2995f31…_<key>` attributes do nothing there. Either use
a bootstrap endpoint or set up each key you need on your own app: register a
directory extension whose name matches the config key exactly, add it as an
ID-token optional claim (it reaches the add-in as `extn.<key>`), and swap your
app's ID (no hyphens) into the `extension_…_<key>` commands below. Any config key works this
way except `entra_sso`, `graph_client_id`, `graph_cloud`, `entra_scope`,
`gateway_auth_source` and `allow_1p`, which the add-in reads from the manifest
only. The 256-character limit still applies, so a longer value, such as most
`access_policies` arrays, goes in the manifest or a bootstrap response.
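
A minimal sketch of the bring-your-own setup, assuming the commercial Graph
host (`graph.microsoft.com`) and an `az login` that can edit the app
registration. The helper names and the sample app ID are hypothetical.

```bash
# Hypothetical helper: byo_attr <app-id> <key> prints the Graph property name.
byo_attr() {
  printf 'extension_%s_%s\n' "$(printf '%s' "$1" | tr -d '-')" "$2"
}

# Hypothetical helper: register_key <app-id> <key> registers the extension.
register_key() {
  case "$2" in
    entra_sso|graph_client_id|graph_cloud|entra_scope|gateway_auth_source|allow_1p)
      echo "$2 is manifest-only" >&2; return 1 ;;
  esac
  # This Graph path takes the app's object ID, not its client ID.
  obj_id=$(az ad app show --id "$1" --query id -o tsv) || return 1
  # Assumption: commercial cloud host.
  az rest --method POST \
    --uri "https://graph.microsoft.com/v1.0/applications/$obj_id/extensionProperties" \
    --body "{\"name\":\"$2\",\"dataType\":\"String\",\"targetObjects\":[\"User\"]}"
}

# Hypothetical helper: claim_entry <app-id> <key> prints an optional-claim entry.
claim_entry() {
  printf '{"name":"%s","source":"user","essential":false}\n' "$(byo_attr "$1" "$2")"
}

# Placeholder app ID.
claim_entry 00001111-aaaa-2222-bbbb-3333cccc4444 azure_api_key
```

Run `register_key <app-id> <key>` once per key, then add each printed entry to
the `optionalClaims.idToken` array of your app registration. Merging the entry
by hand keeps any claims already configured there.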

## One user

Replace `<upn>` with the user's UPN, `<key>` with an attribute name from the
table, and `<value>` with the value to set. For non-secret keys (regions,
project IDs) this is the normal path. For secrets (`gateway_token`,
`google_client_secret`) the value lands in shell history and this conversation's
transcript; use the bulk CSV path below if that's a problem.

```bash
az rest --method PATCH \
  --uri "https://graph.microsoft.com/v1.0/users/<upn>" \
  --body '{"extension_c2995f3111e74882b7a7ef9def0a0266_<key>":"<value>"}'
```

Success is silent: PATCH returns 204 with an empty body. To verify:

```bash
az rest --method GET --uri "https://graph.microsoft.com/v1.0/users/<upn>?\$select=extension_c2995f3111e74882b7a7ef9def0a0266_<key>"
```
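
The write and the check can be folded into one step. A minimal sketch, assuming
the value contains no double quotes or backslashes (it is not JSON-escaped);
`set_attr` is a hypothetical helper name.

```bash
EXT=extension_c2995f3111e74882b7a7ef9def0a0266_

# Hypothetical helper: set_attr <upn> <key> <value>
set_attr() {
  attr="$EXT$2"
  url="https://graph.microsoft.com/v1.0/users/$1"
  # Assumption: $3 needs no JSON escaping.
  az rest --method PATCH --uri "$url" --body "{\"$attr\":\"$3\"}" || return 1
  # Read the property back; --query extracts just its value.
  got=$(az rest --method GET --uri "$url?\$select=$attr" --query "$attr" -o tsv) || return 1
  if [ "$got" = "$3" ]; then
    echo "✓ $1 $2"
  else
    echo "✗ $1 $2"
    return 1
  fi
}
```

For example: `set_attr bob@acme.com gcp_region europe-west4`.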

Graph reads are immediately consistent with the write — no lag. To dump every
extension attr on a user (without knowing exact key names), use `/beta/`:

```bash
az rest --method GET --uri "https://graph.microsoft.com/beta/users/<upn>" | jq 'to_entries | map(select(.key | startswith("extension"))) | from_entries'
```

## Bulk (CSV, values never enter this chat)

Have the admin prepare `users.csv`. The first column is the UPN; the remaining
column headers are the attribute keys. An empty cell skips that attribute for
that user.

```
upn,gateway_token,gcp_region
alice@acme.com,sk-live-aaa,
bob@acme.com,sk-live-bbb,europe-west4
carol@acme.com,,europe-west4
```
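
A dry check catches bad rows before anything is written. A minimal sketch the
admin can run locally, assuming a plain comma-separated file with no quoted
fields and Anthropic's eight keys; `check_csv` is a hypothetical helper name.

```bash
# Hypothetical helper: check_csv <file>
# Prints row numbers and key names only, never cell values.
check_csv() {
  awk -F, '
    BEGIN {
      split("gateway_token gateway_url gcp_project_id gcp_region google_client_id google_client_secret aws_role_arn aws_region", k, " ")
      for (i in k) allowed[k[i]] = 1
    }
    { sub(/\r$/, "") }   # tolerate CRLF line endings
    NR == 1 {
      n = NF
      for (i = 2; i <= NF; i++) {
        key[i] = $i
        if (!($i in allowed)) { print "header: unsupported key " $i; bad = 1 }
      }
      next
    }
    NF == 0 { next }     # skip blank lines
    # Assumption: no quoted fields, so a comma in a value shows up as an extra column.
    NF != n { print "row " NR ": " NF " columns, expected " n; bad = 1; next }
    {
      for (i = 2; i <= NF; i++)
        if (length($i) > 256) { print "row " NR ": " key[i] " exceeds 256 chars"; bad = 1 }
    }
    END { exit bad + 0 }
  ' "$1"
}
```

`check_csv users.csv && echo "CSV looks fine"` is safe to paste back, since no
values are printed.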

**macOS/Linux:** write this to `apply.sh` next to their CSV (the `read -a` array
syntax is bash-only, so pasting it straight into zsh breaks). They review it,
then run `bash apply.sh`. It splits on every comma and does not JSON-escape, so
values can't contain commas or double quotes. You only see ✓/✗; don't `cat`
either file.

```bash
#!/bin/bash
EXT=extension_c2995f3111e74882b7a7ef9def0a0266_
{
  IFS=, read -ra keys
  while IFS=, read -ra vals; do
    upn="${vals[0]}"
    for i in "${!keys[@]}"; do
      [ "$i" -eq 0 ] || [ -z "${vals[$i]}" ] && continue
      az rest --method PATCH --uri "https://graph.microsoft.com/v1.0/users/$upn" \
        --body "{\"${EXT}${keys[$i]}\":\"${vals[$i]}\"}" \
        && echo "✓ $upn ${keys[$i]}" || echo "✗ $upn ${keys[$i]}"
    done
  done
} < users.csv
```

**Windows:** write this to `apply.ps1` next to their CSV. `Import-Csv` uses the
header row as property names; they run `.\apply.ps1` in PowerShell.

```powershell
$EXT = 'extension_c2995f3111e74882b7a7ef9def0a0266_'
Import-Csv users.csv | ForEach-Object {
  $upn = $_.upn
  $_.PSObject.Properties | Where-Object { $_.Name -ne 'upn' -and $_.Value } | ForEach-Object {
    $body = @{ "$EXT$($_.Name)" = $_.Value } | ConvertTo-Json -Compress
    az rest --method PATCH --uri "https://graph.microsoft.com/v1.0/users/$upn" --body $body
    if ($?) { "OK $upn $($_.Name)" } else { "FAIL $upn $($_.Name)" }
  }
}
```

Report the ✓ and ✗ counts (`OK` and `FAIL` on Windows). A 404 means the UPN is
wrong. A 403 means the `az login` session lacks `User.ReadWrite.All`; they need
to re-consent or use an admin account.
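
A small sketch for producing those counts from either script's output;
`summarize` is a hypothetical helper name, and it assumes the status lines keep
the format the scripts print.

```bash
# Hypothetical helper: reads status lines on stdin, echoes failures, prints totals.
# Assumption: lines start with a ✓/OK or ✗/FAIL marker followed by a space.
summarize() {
  awk '
    /^(✓|OK) /   { ok++ }
    /^(✗|FAIL) / { bad++; print }
    END { printf "%d ok, %d failed\n", ok, bad }
  '
}

printf '✓ alice@acme.com gateway_token\n✗ bob@acme.com gcp_region\n' | summarize
# ✗ bob@acme.com gcp_region
# 1 ok, 1 failed
```

Run it as `bash apply.sh | summarize`. Status lines carry only UPNs and key
names, so the summary is safe to share.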

## Propagation delay

Graph writes succeed immediately, but the add-in reads these values from the
user's ID token at NAA (nested app authentication) sign-in, and Azure's STS
caches token claims. Expect **up to an hour** before the new value appears for
a given user. If they open the add-in right after the PATCH and it behaves as
if unconfigured, that's the cache, not a failure. Tell them to wait and retry;
fully quitting the Office app (not just closing the taskpane) forces a fresh
NAA token on next launch.
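
To tell a failed write from a stale token, check Graph first. A minimal triage
sketch, assuming Anthropic's app and the one-hour window above; `triage` is a
hypothetical helper name.

```bash
# Hypothetical helper: triage <upn> <key> <minutes-since-PATCH>
triage() {
  attr="extension_c2995f3111e74882b7a7ef9def0a0266_$2"
  # Capture the value without printing it; only its presence matters here.
  val=$(az rest --method GET \
    --uri "https://graph.microsoft.com/v1.0/users/$1?\$select=$attr" \
    --query "$attr" -o tsv) || return 1
  if [ -z "$val" ]; then
    echo "not set: redo the PATCH"
  elif [ "$3" -lt 60 ]; then   # assumption: 60-minute claim cache
    echo "likely cached: wait, then quit and relaunch Office"
  else
    echo "past the window: check entra_sso=1 and any bootstrap override"
  fi
}
```

For example: `triage bob@acme.com gcp_region 15`.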
